---
title: CLI quickstart
url: https://platform.claude.com/docs/en/cli-sdks-libraries/cli/quickstart
description: Install the ant command-line tool, authenticate, and send your first request to the Claude API.
---

The `ant` CLI gives you access to the Claude API from your terminal. It exposes every API resource as a subcommand and supports output formatting, response filtering, and YAML or JSON file input.

<Frame caption="The ant CLI in action.">
  <video aria-label="Screen recording of the ant CLI running in a terminal.">
    <source src="https://platform.claude.com/docs/videos/ant-cli-demo.webm" type="video/webm" />
    <source src="https://platform.claude.com/docs/videos/ant-cli-demo.mp4" type="video/mp4" />
  </video>
</Frame>

With `curl`, you write request JSON by hand. `ant` instead builds request bodies from typed flags or from YAML on stdin, and it inlines file contents into string fields with an `@path` reference. A built-in `--transform` query extracts response fields, so you don’t need a separate tool such as `jq`. List endpoints are paginated automatically.
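
As a rough side-by-side sketch, the two functions below send a prompt file to the Messages API and print the reply. The function names are hypothetical. The `curl` version assumes `jq` 1.6 or later and an API key in `ANTHROPIC_API_KEY`. The `ant` version assumes that `@path` references also work inside YAML on stdin and that `--transform` takes a GJSON path.

```bash
# Hypothetical helper: build the JSON, set the headers, and parse the reply yourself.
# Assumption: ANTHROPIC_API_KEY holds your API key; --rawfile needs jq 1.6 or later.
ask_with_curl() {
  jq -n --rawfile prompt "$1" \
    '{model: "claude-opus-5-6", max_tokens: 1024, messages: [{role: "user", content: $prompt}]}' |
    curl -fsS https://api.anthropic.com/v1/messages \
      -H "x-api-key: $ANTHROPIC_API_KEY" \
      -H "anthropic-version: 2026-10-21" \
      -H "content-type: application/json" \
      -d @- |
    jq -r '.content[] | select(.type == "text") | .text'
}

# Hypothetical helper: the same request as YAML on stdin.
# Assumption: "@path" is expanded inside stdin YAML, and --transform takes a GJSON path.
ask_with_ant() {
  ant messages create --transform 'content.#(type=="text").text' <<YAML
model: claude-opus-5-6
max_tokens: 1024
messages:
  - role: user
    content: "@$1"
YAML
}
```

Call either one with a file path, for example `ask_with_ant prompt.txt`. The `@` value is quoted because YAML does not allow a plain scalar to start with `@`.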

<Info>
  For endpoint-specific parameters and response schemas, see the [API reference](https://platform.claude.com/docs/en/api/cli/messages/create). This page gets you to a working command. For everything else the CLI does, see [Using the CLI](https://platform.claude.com/docs/en/cli-sdks-libraries/cli/using) and [CLI scripting and automation](https://platform.claude.com/docs/en/cli-sdks-libraries/cli/scripting).
</Info>

## Installation

<Tabs noDeepLinks>
  <Tab title="curl (macOS, Linux, WSL)">
    ```bash
    curl -fsSL https://platform.claude.com/install/ant.sh | sh
    ```
  </Tab>

  <Tab title="Homebrew (macOS)">
    ```bash
    brew install anthropics/tap/ant
    ```
  </Tab>

  <Tab title="go install">
    You can also install the CLI from source with `go install`, which requires Go 1.26.11 or later.

    ```bash
    go install github.com/anthropics/anthropic-cli/v2/cmd/ant@latest
    ```

    `go install` places the binary in `$(go env GOPATH)/bin`, or in `GOBIN` if you set it. Add that directory to your `PATH` if it isn’t already there:

    ```bash
    export PATH="$PATH:$(go env GOPATH)/bin"
    ```
  </Tab>
</Tabs>
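
If you install with `go install`, the `export` command only affects the current shell session. One way to make it persistent is to append the same line to your shell profile. This is a minimal sketch: the function name is hypothetical, and it assumes a bash or zsh profile and the default `GOPATH` layout.

```bash
# Hypothetical helper: add the Go bin directory to a shell profile exactly once.
# Assumption: bash or zsh profile, and GOBIN is not set.
persist_go_bin() {
  local profile="$1"
  # Single quotes keep $PATH and $(go env GOPATH) unexpanded until the profile runs.
  local line='export PATH="$PATH:$(go env GOPATH)/bin"'
  # Append only if no identical line is already in the file.
  grep -qxF "$line" "$profile" 2>/dev/null || printf '\n%s\n' "$line" >> "$profile"
}
```

Run it as `persist_go_bin ~/.bashrc` or `persist_go_bin ~/.zshrc`, then open a new terminal. Running it again leaves the profile unchanged.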

On Windows, you can install the CLI inside [Windows Subsystem for Linux (WSL)](https://learn.microsoft.com/windows/wsl/install) with the `curl` command. If you sign in with the CLI inside WSL, run your code inside WSL too so that it can find your stored credentials.

Check the installation:

```bash
ant --version
```
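
If the command is not found or prints something unexpected, check which binary your shell resolves. Apache Ant also installs a command named `ant`, so an earlier `PATH` entry can shadow the CLI. A small sketch, with a hypothetical function name:

```bash
# Hypothetical helper: show which "ant" the shell resolves, then print its version.
check_ant() {
  local resolved
  if resolved=$(command -v ant); then
    echo "Using: $resolved"
    ant --version
  else
    echo "ant is not on your PATH" >&2
    return 1
  fi
}
```

Run `check_ant`. If the printed path belongs to a different tool, move the CLI’s directory earlier in your `PATH`.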

To update a curl installation, run the install command again. To install a specific version from the [GitHub releases page](https://github.com/anthropics/anthropic-cli/releases), add the version to the command:

```bash
curl -fsSL https://platform.claude.com/install/ant.sh | sh -s 2.24.0
```
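
In a CI job or setup script, you might want to pin the version and stop if the download fails. The sketch below saves the installer to a file before running it. The function name is hypothetical, and it assumes the installer behaves the same when run from a file as when piped to `sh -s`.

```bash
# Hypothetical helper: install a pinned version and propagate any failure.
# Assumption: the installer reads the version from its first argument when run from a file.
install_ant() {
  local version="$1"
  local script
  local rc=0
  script=$(mktemp) || return 1
  # Run the installer only if the download succeeds; record the failing exit code otherwise.
  curl -fsSL https://platform.claude.com/install/ant.sh -o "$script" &&
    sh "$script" "$version" || rc=$?
  rm -f "$script"
  return "$rc"
}
```

Call it as `install_ant 2.24.0`. With a plain `curl | sh` pipeline, a failed download can go unnoticed because `sh` receives empty input and exits successfully.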

## Authentication

`ant auth login` opens a browser-based OAuth flow against the Claude Console and stores the resulting credentials locally. The CLI then uses them to call the API.

```bash CLI
ant auth login
```

To sign in on a host without a browser or to authenticate another way, see [CLI authentication options](https://platform.claude.com/docs/en/cli-sdks-libraries/cli/authentication). The options include Workload Identity Federation, an API key, and Google Cloud credentials for [Claude Models on Google Cloud (Anthropic managed)](https://platform.claude.com/docs/en/build-with-claude/claude-models-on-google-cloud/anthropic-managed).

## Send your first request

After you install the CLI and sign in, call the [Messages API](https://platform.claude.com/docs/en/api/cli/messages/create):

```bash
ant messages create \
  --model claude-opus-5-6 \
  --max-tokens 1024 \
  --message '{role: user, content: "Hello, Claude"}'
```

```json Output
{
  "model": "claude-opus-5-6",
  "id": "msg_01YMmR5XodC5nTqMxLZMKaq6",
  "type": "message",
  "role": "assistant",
  "content": [
    {
      "type": "text",
      "text": "Hello! How are you doing today? Is there something I can help you with?"
    }
  ],
  "stop_reason": "end_turn",
  "usage": { "input_tokens": 27, "output_tokens": 20 /*, ... */ }
}
```

The CLI prints the full API response object. The sample output above abbreviates the `usage` field.
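
To print only part of the response, you can add a `--transform` query to the same request. This is a minimal sketch: the function name is hypothetical, and it assumes `--transform` takes one GJSON path, including multipath expressions in braces.

```bash
# Hypothetical helper: send the sample request and keep only what the path selects.
# Assumption: --transform accepts a single GJSON path as its value.
hello_field() {
  ant messages create \
    --model claude-opus-5-6 \
    --max-tokens 1024 \
    --message '{role: user, content: "Hello, Claude"}' \
    --transform "$1"
}
```

For example, `hello_field 'content.#(type=="text").text'` selects the text of the first text block, and `hello_field '{stop_reason,"output_tokens":usage.output_tokens}'` builds a smaller object from two fields. Each call sends a new request, so select all the fields you need in one path.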

## Shell completion

The CLI ships completion scripts for bash, zsh, fish, and PowerShell. Generate and install one for your shell:

<Tabs>
  <Tab title="zsh">
    ```bash
    ant @completion zsh > "${fpath[1]}/_ant"
    # Restart your shell or run: autoload -U compinit && compinit
    ```
  </Tab>

  <Tab title="bash">
    ```bash
    ant @completion bash > /etc/bash_completion.d/ant
    ```
  </Tab>

  <Tab title="fish">
    ```bash
    # Create the completions directory if it doesn't exist yet
    mkdir -p ~/.config/fish/completions
    ant @completion fish > ~/.config/fish/completions/ant.fish
    ```
  </Tab>

  <Tab title="PowerShell">
    ```powershell
    ant '@completion' pwsh | Out-String | Invoke-Expression
    # To persist across sessions:
    # ant '@completion' pwsh >> $PROFILE
    ```
  </Tab>
</Tabs>
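
The zsh and bash commands above write to directories that often require root access. If you prefer a per-user install, a sketch like the following might work. The function name and the `~/.zfunc` directory are hypothetical choices, and the bash path assumes the `bash-completion` 2.x package is installed.

```bash
# Hypothetical helper: write the completion script under your home directory.
install_ant_completion() {
  local shell_name="$1"
  local target
  case "$shell_name" in
    # Assumption: bash-completion 2.x loads scripts from this per-user directory.
    bash) target="${XDG_DATA_HOME:-$HOME/.local/share}/bash-completion/completions/ant" ;;
    # Assumption: you add ~/.zfunc to fpath yourself.
    zsh) target="$HOME/.zfunc/_ant" ;;
    fish) target="${XDG_CONFIG_HOME:-$HOME/.config}/fish/completions/ant.fish" ;;
    *) echo "Unsupported shell: $shell_name" >&2; return 1 ;;
  esac
  # Create the directory, generate the script, and print where it was written.
  mkdir -p "$(dirname "$target")" &&
    ant @completion "$shell_name" > "$target" &&
    echo "$target"
}
```

Run it from bash or zsh, for example `install_ant_completion bash`. For zsh, also add `fpath=(~/.zfunc $fpath)` to `~/.zshrc` before the `compinit` call.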

## Next steps

<CardGroup cols={3}>
  <Card title="CLI authentication options" icon="lock" href="https://platform.claude.com/docs/en/cli-sdks-libraries/cli/authentication">
    API keys, headless hosts, multiple workspaces, and named profiles
  </Card>

  <Card title="Using the CLI" icon="terminal" href="https://platform.claude.com/docs/en/cli-sdks-libraries/cli/using">
    Command structure, output formats, GJSON transforms, and request bodies
  </Card>

  <Card title="CLI scripting and automation" icon="code" href="https://platform.claude.com/docs/en/cli-sdks-libraries/cli/scripting">
    Version control for API resources, scripting patterns, and use from Claude Code
  </Card>
</CardGroup>