---
title: CLI authentication options
url: https://platform.claude.com/docs/en/cli-sdks-libraries/cli/authentication
description: Authenticate the ant CLI with interactive sign-in, API keys, named profiles, and Workload Identity Federation.
---

The `ant` CLI supports several credential sources. The [CLI quickstart](https://platform.claude.com/docs/en/cli-sdks-libraries/cli/quickstart#authentication) covers the one-command sign-in (`ant auth login`). This page covers every option in full.

## Interactive sign-in

To call the API from your own machine, sign in with `ant auth login`. It opens a browser-based OAuth flow against the Claude Console. The CLI stores the resulting credentials under `$ANTHROPIC_CONFIG_DIR` (see [Configuration directory](https://platform.claude.com/docs/en/manage-claude/wif-reference#configuration-directory) for the OS-specific default). On a remote host or in any environment without a local browser, pass `--no-browser` to print the authorize URL. Then, paste the returned code back into the terminal.

```bash CLI
ant auth login

# On a remote host without a browser:
ant auth login --no-browser

# Select a specific workspace and skip the browser picker:
ant auth login --workspace-id wrkspc_01...

# If the profile that you name with --profile doesn't exist,
# the sign-in creates it.
ant auth login --profile work
```

The CLI stores each sign-in under a profile. The first time you sign in under a profile, you select a [workspace](https://platform.claude.com/docs/en/manage-claude/workspaces) in the browser. If you belong to more than one Claude Console organization, you select the organization first. The issued token is [scoped to that workspace](https://platform.claude.com/docs/en/manage-claude/workspaces#api-keys-and-resource-scoping), so the CLI can only see resources that belong to it. Pass `--workspace-id` to select a workspace directly and skip the workspace picker.

The profile keeps that organization and workspace for its later sign-ins. To work in another organization or workspace, sign in under a new profile (see [Switch between workspaces](https://platform.claude.com/docs/en/cli-sdks-libraries/cli/authentication#switch-between-workspaces)). You can also change the profile’s organization or workspace and sign in again (see [Manage profiles](https://platform.claude.com/docs/en/cli-sdks-libraries/cli/authentication#manage-profiles)).

Interactive sign-in is intended for local development and scripting on your own machine. For non-interactive workloads such as CI, servers, and containers, use [Workload Identity Federation](https://platform.claude.com/docs/en/manage-claude/workload-identity-federation) instead.

Signing in writes credentials to `credentials/<profile>.json` in the configuration directory. The first sign-in for a profile also creates `configs/<profile>.json` there.
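
To see where those two files land for a given profile, you can build the paths from the configuration directory. The following is a minimal sketch for Linux and macOS: `profile_paths` is a hypothetical helper. When `ANTHROPIC_CONFIG_DIR` is unset, `ant` uses `$XDG_CONFIG_HOME/anthropic` if `XDG_CONFIG_HOME` is set, and `~/.config/anthropic` otherwise. On Windows, the default is `%APPDATA%\Anthropic`.

```bash
# Hypothetical helper: print the config and credential paths for a profile.
profile_paths() {
  local profile="${1:-default}"
  # Fall back to $XDG_CONFIG_HOME/anthropic, then ~/.config/anthropic, when the variable is unset.
  local dir="${ANTHROPIC_CONFIG_DIR:-${XDG_CONFIG_HOME:-$HOME/.config}/anthropic}"
  printf '%s\n' "$dir/configs/$profile.json" "$dir/credentials/$profile.json"
}

profile_paths work
```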

A sign-in that names a profile, with `--profile` or `ANTHROPIC_PROFILE`, makes that profile the [active profile](https://platform.claude.com/docs/en/manage-claude/wif-reference#active-profile). Any command that doesn’t name a profile, including a sign-in, uses the active profile. Until you make another profile active, the active profile is `default`.

To remove the active profile’s stored credentials, run `ant auth logout`. The profile keeps its organization and workspace. To remove every profile, including those settings, run `ant auth logout --all`.
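
Because `--all` discards every profile’s settings as well as its credentials, you might want a confirmation step in front of it. One possible sketch, where `logout_all_confirmed` is a hypothetical wrapper and not part of the CLI:

```bash
# Hypothetical wrapper: ask before removing every profile.
logout_all_confirmed() {
  local answer
  printf 'Remove every profile and credential? [y/N] ' >&2
  read -r answer
  case "$answer" in
    y|Y) ant auth logout --all ;;
    # Any other answer leaves the profiles untouched.
    *)   echo 'Nothing removed.' >&2; return 1 ;;
  esac
}
```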

## Admin access

To manage your organization from the CLI, for example with the organization commands for the [Admin API](https://platform.claude.com/docs/en/manage-claude/admin-api), you need the latest version of `ant`. To install it, see [Installation](https://platform.claude.com/docs/en/cli-sdks-libraries/cli/quickstart#installation) in the CLI quickstart. To sign in with the `org:admin` scope, you need the admin role (see the Admin API page’s [Organization roles and permissions](https://platform.claude.com/docs/en/manage-claude/admin-api#organization-roles-and-permissions) section).

Unlike a regular sign-in, which works in one workspace, an admin sign-in can make changes across your organization.

The following commands change environment variables, so run them in a shell that you keep for administration. They list your profiles, unset `ANTHROPIC_API_KEY`, sign in under a separate profile with the `org:admin` scope, and export the token. The `--admin` flag in the `ant auth login` command adds the `org:admin` scope to the scopes that a sign-in already requests.

The sign-in also makes the `admin` profile the CLI’s active profile, and that change applies to your other shells too. Until you switch back, clients in those shells that use the active profile, such as the `ant` CLI, can run as an admin.

```bash CLI
# List your profiles. An asterisk marks the active one.
# Note it, so that you can switch back later:
ant profile list

# Unset the API key variable.
# While that variable is set, the SDK and the CLI use the key and not the token:
unset ANTHROPIC_API_KEY

ant auth login --profile admin --admin
export ANTHROPIC_AUTH_TOKEN="$(ant auth print-credentials \
  --profile admin --access-token)"
```

In this shell, the SDK and the `ant` CLI send the exported token on every call, whichever profile is active.

If the sign-in fails with `This organization doesn't allow signing in without an API key`, rerun the commands with `--scope "org:admin"` in place of `--admin`. The resulting token can manage your organization but can’t call Claude.

Organization webhooks need a different sign-in. See [Sign in for organization webhooks](https://platform.claude.com/docs/en/manage-claude/admin-api-keys#sign-in-for-organization-webhooks).

Run organization commands in the shell where you exported the token. For example, `ant organization:users list` lists your organization’s members.

The token in `ANTHROPIC_AUTH_TOKEN` is short-lived, and nothing updates the variable when the token expires. When requests start to return 401, follow these steps:

1. Rerun the `export` command, which gets a new token if the old one has expired.
2. If requests still return 401, sign in again with the same `ant auth login` command that you used, and rerun the `export` command.
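
Both steps can be sketched as one shell function. Here `refresh_admin_token` is a hypothetical helper; the sketch assumes that you signed in under the `admin` profile.

```bash
# Hypothetical helper. With no arguments, it only re-exports the token (step 1).
# With your original sign-in flags, it signs in again first (step 2).
refresh_admin_token() {
  local token
  if [ "$#" -gt 0 ]; then
    ant auth login --profile admin "$@"
  fi
  token=$(ant auth print-credentials --profile admin --access-token)
  export ANTHROPIC_AUTH_TOKEN="$token"
}
```

Run `refresh_admin_token` for step 1. For step 2, run `refresh_admin_token --admin`, or `refresh_admin_token --scope "org:admin"` if you signed in that way.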

When you finish your admin work, undo what the sign-in commands changed. How you reset the active profile depends on whether you have a profile other than the one you signed in under:

* **You have another profile:** Switch back to the profile that was active before you signed in. If it was `default`, run `ant profile activate default`.
* **You have no other profile:** Run `ant auth logout --all` so that the profile you signed in under doesn’t stay active. The command revokes the tokens on the server and removes every profile and credential.

If you switched back, the profile you signed in under keeps its credential on disk. If you won’t need that credential for your next admin session, run `ant auth logout --profile` with the profile’s name, such as `admin`. That revokes its tokens on the server and deletes the credential.

The `unset` and `export` commands changed environment variables only in the shell where you ran them. To undo them, do one of these:

* Close that shell.
* To keep using the shell, unset `ANTHROPIC_AUTH_TOKEN`, and set `ANTHROPIC_API_KEY` again if you use it.
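
The cleanup steps can be sketched as a single function. `end_admin_session` and its `--only-profile` argument are hypothetical (neither belongs to `ant`), and the sketch assumes that you signed in under `admin` and don’t want to keep its credential.

```bash
# Hypothetical helper. Pass the profile to switch back to, or
# --only-profile (an argument of this helper, not of ant) if none exists.
end_admin_session() {
  if [ -z "${1:-}" ]; then
    echo 'Usage: end_admin_session <previous-profile> | --only-profile' >&2
    return 2
  fi
  # Stop sending the admin token from this shell.
  unset ANTHROPIC_AUTH_TOKEN
  case "$1" in
    --only-profile)
      ant auth logout --all
      ;;
    *)
      ant profile activate "$1" || return 1
      # Assumption: you don't need the admin credential for your next session.
      ant auth logout --profile admin
      ;;
  esac
}
```

For example, `end_admin_session default` switches back to `default`. The function requires an explicit argument so that a forgotten profile name can’t trigger `--all`. It doesn’t restore `ANTHROPIC_API_KEY`; set that again yourself if you use it.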

## API key

The CLI also reads your API key from the `ANTHROPIC_API_KEY` environment variable. Get a key from the [Claude Console](https://platform.claude.com/keys/api-keys).

<Tabs>
  <Tab title="zsh">
    ```bash
    echo 'export ANTHROPIC_API_KEY=sk-ant-api03-...' >> ~/.zshrc
    source ~/.zshrc
    ```
  </Tab>

  <Tab title="bash">
    ```bash
    echo 'export ANTHROPIC_API_KEY=sk-ant-api03-...' >> ~/.bashrc
    source ~/.bashrc
    ```
  </Tab>

  <Tab title="Windows">
    ```powershell
    setx ANTHROPIC_API_KEY "sk-ant-api03-..."
    ```

    Open a new terminal for the change to take effect.
  </Tab>
</Tabs>

To override the key for a single run, pass [`--api-key-stdin`](https://platform.claude.com/docs/en/cli-sdks-libraries/cli/using#global-flags) and pipe the key to the command. To point at a different API host, set `ANTHROPIC_BASE_URL` or pass `--base-url`.
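
As a minimal sketch of a single-run override, the following function pipes a key from a file. `ant_with_key_file` and the key file are hypothetical, and the sketch assumes that `--api-key-stdin` can precede the subcommand like other global flags.

```bash
# Hypothetical helper: run one ant command with a key read from a file.
ant_with_key_file() {
  local key_file="$1"
  shift
  # Strip line endings so that only the key reaches ant.
  # Assumption: --api-key-stdin is accepted before the subcommand.
  tr -d '\r\n' < "$key_file" | ant --api-key-stdin "$@"
}
```

For example, `ant_with_key_file ./other-key.txt models list` uses the key in that file for one command. Piping keeps the key out of your shell history and the command’s arguments.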

If you use a [personal or service account key](https://platform.claude.com/docs/en/manage-claude/api-keys#key-types) scoped to the organization, [specify the workspace](https://platform.claude.com/docs/en/manage-claude/api-keys#select-a-workspace) to run your command in. Set the `ANTHROPIC_WORKSPACE_ID` environment variable, which the CLI reads automatically, or use the [`--workspace-id` flag](https://platform.claude.com/docs/en/cli-sdks-libraries/cli/using#global-flags). The value must be a `wrkspc_...` ID.

```bash CLI
ant messages create \
  --workspace-id wrkspc_01... \
  --model claude-opus-5-6 \
  --max-tokens 1024 \
  --message '{role: user, content: "Hello, Claude"}'
```
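
To use the environment variable instead of the flag, you can set it for a single command. In this sketch, `ant_in_workspace` is a hypothetical wrapper, and its check covers only the `wrkspc_` prefix, not whether the workspace exists.

```bash
# Hypothetical wrapper: run one ant command in the given workspace.
ant_in_workspace() {
  local workspace="$1"
  shift
  # Catch a workspace name passed in place of an ID.
  case "$workspace" in
    wrkspc_?*) ;;
    *) echo "Expected a wrkspc_... ID, got: $workspace" >&2; return 2 ;;
  esac
  # The assignment applies to this ant command only.
  ANTHROPIC_WORKSPACE_ID="$workspace" ant "$@"
}
```

For example, run `ant_in_workspace wrkspc_01... models list` with your full workspace ID.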

## Claude Models on Google Cloud (Anthropic managed)

To call [Claude Models on Google Cloud (Anthropic managed)](https://platform.claude.com/docs/en/build-with-claude/claude-models-on-google-cloud/anthropic-managed), the CLI uses Google Application Default Credentials instead of `ant auth login` or an API key. To set up the CLI, follow these steps:

1. **Set up the credentials:** See [Authentication on Claude Models on Google Cloud (Anthropic managed)](https://platform.claude.com/docs/en/build-with-claude/claude-models-on-google-cloud/anthropic-managed#authentication).
2. **Set your project ID and workspace ID:** Pass `--google-cloud-project` and `--google-cloud-workspace-id`, or set `ANTHROPIC_GOOGLE_CLOUD_PROJECT` and `ANTHROPIC_GOOGLE_CLOUD_WORKSPACE_ID`. For the other settings and their defaults, see [Project, location, and workspace resolution](https://platform.claude.com/docs/en/build-with-claude/claude-models-on-google-cloud/anthropic-managed#project-location-and-workspace-resolution).
3. **Leave competing settings unset:** An API key, an authentication token, a configuration profile, or Anthropic’s federation variables can take precedence over these settings. Before you run a command, check [which settings to leave unset](https://platform.claude.com/docs/en/build-with-claude/claude-models-on-google-cloud/anthropic-managed#credential-precedence).
4. **Confirm that the CLI uses these settings:** Run `ant auth status` and check that the `Google Cloud` row is marked `(active)`. If you set them with flags, pass the same flags to `ant auth status`.
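
Steps 2 and 3 can be sketched as a wrapper that changes the environment only for the command it runs. `ant_gcp` is a hypothetical name, and the list of unset variables is an assumption: it doesn’t cover federation variables or a stored profile, so check the linked precedence section for the full list.

```bash
# Hypothetical wrapper. The parentheses run the body in a subshell,
# so your own shell keeps its variables.
ant_gcp() (
  # Assumption: these are the competing variables set in your environment.
  unset ANTHROPIC_API_KEY ANTHROPIC_AUTH_TOKEN ANTHROPIC_PROFILE
  export ANTHROPIC_GOOGLE_CLOUD_PROJECT="$1"
  export ANTHROPIC_GOOGLE_CLOUD_WORKSPACE_ID="$2"
  shift 2
  ant "$@"
)
```

For step 4, run `ant_gcp <project-id> <workspace-id> auth status` with your own IDs, so that the status check sees the same environment as your other commands.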

## Check authentication status

`ant auth status` prints the credential source the CLI selected (API key environment variable, OAuth sign-in, federation, Google Cloud, or profile), the active profile, the workspace the active token is scoped to, and the configuration directory paths. Use it to diagnose why a workload picked the wrong credential or workspace.

```bash CLI
ant auth status
```

```text
Active profile:  default
Config dir:      ~/.config/anthropic
Profile config:  ~/.config/anthropic/configs/default.json
Credentials:     ~/.config/anthropic/credentials/default.json

Credentials
  (active) * Profile (user_oauth) [via active_config]       sk-ant-oat01-EXA...
...

Workspace
  (active) * Workspace                                      wrkspc_01... (Engineering)
```

Read the `(active)` rows to see which credential source and workspace the CLI selected. The command reports status and doesn’t perform a health check, so don’t script against its exit status. For the full ordering of credential sources, see [Credential precedence](https://platform.claude.com/docs/en/manage-claude/wif-reference#credential-precedence).
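
To read only those rows, you can filter the output. This sketch assumes that the output keeps the literal `(active)` marker shown in the sample; `active_rows` is a hypothetical helper meant for reading at a terminal, not for automated checks.

```bash
# Hypothetical helper: show only the rows marked (active).
# Extra arguments, such as --profile work, pass through to ant.
active_rows() {
  # Assumption: the output marks selected rows with the literal text "(active)".
  ant auth status "$@" 2>&1 | grep -F '(active)'
}
```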

## Switch between workspaces

A token from an interactive sign-in is scoped to one workspace at most. To use the CLI against more than one workspace, sign in to each under its own named profile, then switch between them:

```bash CLI
# 1. Create the profile (interactive; pick the other workspace in the
#    browser, or pass --workspace-id to skip the picker):
ant auth login --profile other-ws

# 2. The sign-in made other-ws active. Switch back to your day-to-day
#    profile, such as default:
ant profile activate default

# 3. Use other-ws for one command, with either the flag or the variable.
#    Later commands still use default:
ant --profile other-ws models list
ANTHROPIC_PROFILE=other-ws ant models list
```

Run [`ant auth status`](https://platform.claude.com/docs/en/cli-sdks-libraries/cli/authentication#check-authentication-status) to confirm which profile and workspace are active.
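
Because `--profile` selects a profile for one command, you can run the same command against several workspaces without changing the active profile. A minimal sketch, assuming that you’ve already signed in under each profile; `list_models_per_profile` is a hypothetical helper:

```bash
# Hypothetical helper: list models once per named profile.
# Assumption: each profile already holds credentials from a sign-in.
list_models_per_profile() {
  local profile
  for profile in "$@"; do
    printf '== %s ==\n' "$profile"
    ant --profile "$profile" models list
  done
}
```

For example, `list_models_per_profile default other-ws` prints one labeled section per profile.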

<Note>
  An `ANTHROPIC_API_KEY` or `ANTHROPIC_AUTH_TOKEN` in your environment takes precedence over the active profile and over a profile named by `ANTHROPIC_PROFILE` (see [Credential precedence](https://platform.claude.com/docs/en/manage-claude/wif-reference#credential-precedence)). API requests then use that credential, and `ant` prints a note on stderr that says so.
</Note>

With the [latest version of `ant`](https://platform.claude.com/docs/en/cli-sdks-libraries/cli/quickstart#installation), API requests follow these rules unless you pipe a key or token to the command:

* **`--profile` and credentials:** Requests ignore `ANTHROPIC_API_KEY` and `ANTHROPIC_AUTH_TOKEN`, so pass `--profile` to use a profile while either variable is set. They also drop any `Authorization` or `X-Api-Key` line in `ANTHROPIC_CUSTOM_HEADERS`. See [Custom headers](https://platform.claude.com/docs/en/cli-sdks-libraries/cli/using#custom-headers) in Using the CLI.
* **`--profile` and the base URL:** Requests ignore `ANTHROPIC_BASE_URL`. They go to `--base-url` if you pass it. Otherwise, they go to the profile’s `base_url`. If the profile has none, they go to `https://api.anthropic.com`.
* **A signed-out profile:** Requests fail if you pass the profile with `--profile` and it holds no federation settings.
* **A profile that doesn’t exist:** Requests fail if `--profile` names the profile. If `ANTHROPIC_PROFILE` names it, they fail unless `ANTHROPIC_API_KEY` or `ANTHROPIC_AUTH_TOKEN` is set.
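
The credential and base URL rules can be modeled as two small functions. This is a simplified sketch of the rules on this page, not the CLI’s implementation: both function names are hypothetical, an empty `ANTHROPIC_API_KEY` still counts as set, and empty values of the other variables, piped keys, federation, Google Cloud, and the failure cases are left out.

```bash
# Hypothetical model: which credential a request uses.
# $1 is the --profile value, or empty if you don't pass the flag.
# An empty ANTHROPIC_API_KEY still wins its precedence slot.
credential_source() {
  if [ -n "${1:-}" ]; then
    echo "profile $1"                  # --profile ignores both variables
  elif [ -n "${ANTHROPIC_API_KEY+set}" ]; then
    echo "ANTHROPIC_API_KEY"           # the key wins over the token
  elif [ -n "${ANTHROPIC_AUTH_TOKEN:-}" ]; then
    echo "ANTHROPIC_AUTH_TOKEN"
  elif [ -n "${ANTHROPIC_PROFILE:-}" ]; then
    echo "profile $ANTHROPIC_PROFILE"
  else
    echo "active profile"
  fi
}

# Hypothetical model: the base URL when you pass --profile.
# $1 is the --base-url value and $2 is the profile's base_url; either can be empty.
base_url_with_profile() {
  echo "${1:-${2:-https://api.anthropic.com}}"
}
```

In this model, while `ANTHROPIC_API_KEY` is set, `--profile other-ws` selects the profile but `ANTHROPIC_PROFILE=other-ws` doesn’t.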

## Manage profiles

The `ant profile` subcommands inspect and edit profile state directly:

```bash CLI
# List your profiles:
ant profile list

# Inspect one profile:
ant profile get --profile other-ws

# Change the workspace recorded in a profile:
ant profile set workspace_id wrkspc_01... --profile other-ws
```

The writable keys for `ant profile set` are `workspace_id`, `base_url`, `organization_id`, `scope`, `client_id`, and `console_url`. Setting `workspace_id` records the target workspace in the profile’s configuration, but credentials that were already issued stay scoped to the previous workspace. To get a token for the new workspace, run `ant auth login` again under that profile.
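
Moving a profile to another workspace therefore takes two commands, sketched here as one function. `retarget_profile` is a hypothetical helper, and it assumes that `ant profile set` exits with a nonzero status when it fails.

```bash
# Hypothetical helper: point a profile at a new workspace and get a matching token.
retarget_profile() {
  local profile="$1" workspace="$2"
  # Record the workspace. Assumption: ant exits nonzero if this fails.
  ant profile set workspace_id "$workspace" --profile "$profile" || return 1
  # Sign in again so that the new token is scoped to that workspace.
  ant auth login --profile "$profile"
}
```

The sign-in names the profile, so it also makes that profile active. Run `ant profile activate` with your previous profile’s name to switch back.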

For the profile file schema and the federation block, see [Profile configuration file](https://platform.claude.com/docs/en/manage-claude/wif-reference#profile-configuration-file). For Workload Identity Federation, see [Authentication](https://platform.claude.com/docs/en/manage-claude/authentication) and the [WIF reference](https://platform.claude.com/docs/en/manage-claude/wif-reference).

## Next steps

<CardGroup cols={3}>
  <Card title="Using the CLI" icon="terminal" href="https://platform.claude.com/docs/en/cli-sdks-libraries/cli/using">
    Command structure, output formats, GJSON transforms, and request bodies
  </Card>

  <Card title="CLI scripting and automation" icon="code" href="https://platform.claude.com/docs/en/cli-sdks-libraries/cli/scripting">
    Version control for API resources, scripting patterns, and use from Claude Code
  </Card>

  <Card title="Workload Identity Federation" icon="cloud" href="https://platform.claude.com/docs/en/manage-claude/workload-identity-federation">
    Non-interactive authentication for CI, servers, and containers
  </Card>
</CardGroup>