---
title: CLI scripting and automation
url: https://platform.claude.com/docs/en/cli-sdks-libraries/cli/scripting
description: Version-control API resources as files with ant apply, chain ant CLI commands in scripts, operate on resources from Claude Code, and authenticate curl calls with CLI credentials.
---

This page covers task-oriented workflows built on the `ant` CLI. For the underlying flags and output options, see [Using the CLI](https://platform.claude.com/docs/en/cli-sdks-libraries/cli/using).

## Version-controlling API resources

To keep agents, environments, and other Claude Managed Agents resources as files in your repository, see [Manage resources as code with ant apply](https://platform.claude.com/docs/en/cli-sdks-libraries/cli/apply).

### Run the applied agent from the shell

Once an agent and environment exist, you can drive a session from the shell:

<Steps>
  <Step title="Start a session">
    Pass the agent and environment IDs to `ant beta:sessions create`. After `ant apply`, you can read both from `claude-lock.json`: each entry under `resources` is named after its source file, such as `./agents/summarizer.md`, and has an `id`.

    ```bash
    ant beta:sessions create \
      --agent agent_011CYm1BLqPXpQRk5khsSXrs \
      --environment-id env_01595EKxaaTTGwwY3kyXdtbs \
      --title "Summarization task"
    ```

    ```json Output
    {
      "id": "session_01JZCh78XvmxJjiXVy3oSi7K",
      "status": "running"
      /* ... */
    }
    ```
  </Step>

  <Step title="Send a user message">
    Copy the session `id` from the previous output into `--session-id`:

    ```bash
    ant beta:sessions:events send \
      --session-id session_01JZCh78XvmxJjiXVy3oSi7K \
      --event '{type: user.message, content: [{type: text, text: "Summarize the benefits of type safety in one sentence."}]}'
    ```
  </Step>

  <Step title="Read the conversation">
    Once the agent has replied, list the session’s messages. Each `--type` names an event type to list. `--transform` picks the text of each message’s first block, and `--raw-output` prints it without quotes. `--format auto` overrides the interactive explorer that list commands open by default in a terminal:

    ```bash
    ant beta:sessions:events list \
      --session-id session_01JZCh78XvmxJjiXVy3oSi7K \
      --type user.message \
      --type agent.message \
      --transform 'content.0.text' \
      --raw-output \
      --format auto
    ```

    ```text Output wrap
    Summarize the benefits of type safety in one sentence.
    Type safety catches errors at compile time rather than runtime, reducing bugs, improving code clarity, enabling better tooling support, and making codebases easier to maintain and refactor with confidence.
    ```

    <Tip>
      To watch a session as it runs, use `ant beta:sessions:events stream --session-id session_01JZCh78XvmxJjiXVy3oSi7K --format jsonl`, which writes each event to stdout as it arrives.
    </Tip>
  </Step>
</Steps>
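
To avoid copying IDs by hand, you can script the first two steps. The following is a minimal sketch that requires `jq`. The helper names `lock_id` and `start_session` are hypothetical. It assumes that `resources` in `claude-lock.json` is an object keyed by file path, that `--transform id --raw-output` also applies to the create response, and that `--event` accepts strict JSON.

```bash
# Hypothetical helper: print the id that claude-lock.json records for a file.
# Assumption: `resources` is an object keyed by file path.
lock_id() {
  # -e makes jq exit non-zero when the entry or its id is missing.
  jq -er --arg file "$1" '.resources[$file].id' claude-lock.json
}

# Hypothetical helper: create a session, send one user message, print the session ID.
# Usage: start_session AGENT_FILE ENVIRONMENT_FILE TITLE MESSAGE
start_session() {
  local agent_id env_id session_id event
  agent_id=$(lock_id "$1") || return 1
  env_id=$(lock_id "$2") || return 1

  # Assumption: --transform and --raw-output work on the create response.
  session_id=$(ant beta:sessions create \
    --agent "$agent_id" \
    --environment-id "$env_id" \
    --title "$3" \
    --transform id --raw-output) || return 1

  # jq escapes quotes and newlines in the message.
  # Assumption: --event accepts strict JSON.
  event=$(jq -cn --arg text "$4" \
    '{type: "user.message", content: [{type: "text", text: $text}]}') || return 1

  ant beta:sessions:events send \
    --session-id "$session_id" \
    --event "$event" >/dev/null || return 1

  printf '%s\n' "$session_id"
}
```

The function returns once the message is sent, not once the agent has replied. Once the agent has replied, pass the printed ID to `ant beta:sessions:events list` to read the response.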

## Scripting patterns

The CLI composes with standard shell tooling: you can pipe its output into other commands and branch on its exit code.

### Chain list output into a second command

On a list command, `--transform id --raw-output` emits one bare ID per line, so standard tools such as `head` and `xargs` apply directly. Capture the first result, then pass it to a follow-up command:

```bash
FIRST_AGENT=$(ant beta:agents list --transform id --raw-output | head -1)

ant beta:agents:versions list --agent-id "$FIRST_AGENT" --format jsonl
```
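
To run the follow-up command for each ID instead of only the first, pipe the list into `xargs`. This sketch reuses the same two commands; the function name `list_all_agent_versions` is hypothetical, and it covers only the IDs that the list command emits.

```bash
# Hypothetical helper: print the versions of each listed agent as JSON Lines.
list_all_agent_versions() {
  # -I {} runs the command once per input line, replacing {} with that line.
  ant beta:agents list --transform id --raw-output |
    xargs -I {} ant beta:agents:versions list --agent-id {} --format jsonl
}
```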

### Inspect errors

When the API returns an error, the CLI prints the method, URL, and response status, then the response body. All of it goes to stderr, and the command exits with code 1.
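
Because the exit code alone does not tell a missing resource from other failures, a script can capture stderr and check the status. The following is a rough sketch: the name `agent_exists` and its return codes are hypothetical, and it assumes the status line contains `: 404 Not Found` for a missing agent.

```bash
# Hypothetical helper. Returns 0 if the agent exists, 1 on a 404, 2 on any other failure.
agent_exists() {
  local err
  # Order matters: 2>&1 sends stderr to the capture, then >/dev/null discards stdout.
  if err=$(ant beta:agents retrieve --agent-id "$1" 2>&1 >/dev/null); then
    return 0
  fi
  case $err in
    # Assumption: the status line contains this text for a missing agent.
    *": 404 Not Found"*) return 1 ;;
    # Pass every other error through so it is not mistaken for "not found".
    *) printf '%s\n' "$err" >&2; return 2 ;;
  esac
}
```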

The `--transform-error` and `--format-error` flags work like `--transform` and `--format`, but on error responses. In this example, `--transform-error` cuts the response down to its `error.message` field, and `--raw-output` prints that field without quotes:

```bash
# No agent has this ID, so the API returns an error
ant beta:agents retrieve --agent-id agent_011CZZVDfwpymJkThABEftc3 \
  --transform-error error.message --raw-output
```

```text Output wrap
GET "https://api.anthropic.com/v1/agents/agent_011CZZVDfwpymJkThABEftc3": 404 Not Found
Agent not found.
```

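The transform applies only to the response body, so the line with the method, URL, and status still prints first. If `--transform-error` matches nothing, the CLI prints the whole response body instead.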
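
To keep only the message in a variable, capture stderr and drop the status line. This is a minimal sketch: `agent_error_message` is a hypothetical name, and it assumes the method, URL, and status always fit on one line, as in the preceding output.

```bash
# Hypothetical helper: print the API error message for an agent lookup.
# Prints nothing when the CLI writes nothing to stderr.
agent_error_message() {
  # Send stderr into the pipe, discard stdout, and skip the first line.
  # Assumption: the first line is the method, URL, and status.
  ant beta:agents retrieve --agent-id "$1" \
    --transform-error error.message --raw-output 2>&1 >/dev/null |
    tail -n +2
}
```

For example, `MSG=$(agent_error_message "$AGENT_ID")` stores the message in `MSG`. The pipeline reports the exit code of `tail` unless you enable `set -o pipefail`.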

## Use the CLI from Claude Code

[Claude Code](https://code.claude.com/docs/en/overview) can run the `ant` CLI for you. With the CLI [installed and authenticated](https://platform.claude.com/docs/en/cli-sdks-libraries/cli/quickstart), you can ask Claude Code to operate on your API resources directly. For example:

* “List my recent agent sessions and summarize which ones errored.”
* “Upload every PDF in `./reports` to the Files API and print the resulting IDs.”
* “Pull the events for session `session_01...` and tell me where the agent got stuck.”

Claude Code runs `ant` commands, parses the structured output, and uses the results to complete your request. You don’t need to write any custom integration code.

## Authenticate curl requests with CLI credentials

To call the API with `curl` or another HTTP client, reuse the credentials from [`ant auth login`](https://platform.claude.com/docs/en/cli-sdks-libraries/cli/quickstart#authentication). Send the access token in the `Authorization` header as a bearer token; the `x-api-key` header is only for [API keys](https://platform.claude.com/docs/en/manage-claude/api-keys). In CI, use [Workload Identity Federation](https://platform.claude.com/docs/en/manage-claude/workload-identity-federation) instead.

`ant auth print-credentials --access-token` prints the active profile’s access token, refreshing it first if it is expired or near expiry:

```bash cURL
curl https://api.anthropic.com/v1/messages \
  -H "Authorization: Bearer $(ant auth print-credentials --access-token)" \
  -H "anthropic-version: 2026-10-21" \
  -H "content-type: application/json" \
  -d '{
    "model": "claude-opus-5-6",
    "max_tokens": 256,
    "messages": [{"role": "user", "content": "hi"}]
  }'
```
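
In a script that makes many requests, you can fetch the token before each call and stop if that step fails, rather than sending an empty bearer token. The following is a sketch: the name `anthropic_post` is hypothetical, and `--fail-with-body` requires curl 7.76.0 or later.

```bash
# Hypothetical helper. Usage: anthropic_post PATH JSON_BODY
anthropic_post() {
  local token
  # Fetch per call so an expired or near-expiry token is refreshed first.
  token=$(ant auth print-credentials --access-token) || return 1
  # Stop if the token is empty.
  [ -n "$token" ] || return 1

  # --fail-with-body exits non-zero on HTTP 400 and above but still prints the body.
  curl --silent --show-error --fail-with-body "https://api.anthropic.com$1" \
    -H "Authorization: Bearer $token" \
    -H "anthropic-version: 2026-10-21" \
    -H "content-type: application/json" \
    -d "$2"
}
```

For example, `anthropic_post /v1/messages "$BODY"` sends the JSON in `BODY` to the Messages endpoint.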

Run [`ant auth status`](https://platform.claude.com/docs/en/cli-sdks-libraries/cli/authentication#check-authentication-status) to confirm which organization and workspace you are logged in to. The command also warns you when an environment variable overrides your login. For the full order of credential sources, see [Credential precedence](https://platform.claude.com/docs/en/manage-claude/wif-reference#credential-precedence).