---
title: Connect to a Managed Agents session from your terminal
url: https://platform.claude.com/docs/en/cli-sdks-libraries/cli/sessions-connect
description: Attach the ant CLI to a Claude Managed Agents session to follow its transcript live, send messages, allow or deny tool calls, or open the session viewer in your browser.
---

`ant beta:sessions connect` attaches your terminal to an existing Claude Managed Agents [session](https://platform.claude.com/docs/en/managed-agents/sessions). It loads the session’s transcript and follows it live as the agent works. You can also step in: send a message, interrupt the agent, or allow or deny a tool call that is waiting for approval. With `--web`, it opens the session in the Claude Console’s session viewer in your browser instead.

The command requires version 1.32.0 or later of the CLI. To install or update the CLI and authenticate, see the [CLI quickstart](https://platform.claude.com/docs/en/cli-sdks-libraries/cli/quickstart).
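
If a setup script needs to enforce this minimum, a field-by-field comparison avoids treating `1.9.0` as newer than `1.32.0`. The following is a minimal sketch. The `version_at_least` helper is hypothetical (not part of `ant`), the `installed` value is a placeholder, and the sketch assumes plain `MAJOR.MINOR.PATCH` strings.

```bash
# Hypothetical helper: succeeds if version $1 is at least version $2.
# Assumes MAJOR.MINOR.PATCH with no "v" prefix or pre-release suffix.
version_at_least() {
  # Sort both versions numerically, field by field, and keep the lower one.
  lowest=$(printf '%s\n%s\n' "$1" "$2" | sort -t. -k1,1n -k2,2n -k3,3n | head -n 1)
  # If the required version is the lower (or equal) one, the check passes.
  [ "$lowest" = "$2" ]
}

installed="1.31.4"  # Placeholder: replace with your installed CLI version.
if version_at_least "$installed" "1.32.0"; then
  echo "ant $installed supports beta:sessions connect"
else
  echo "Update ant to 1.32.0 or later"
fi
```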

## Connect to a session

Pass the ID of a session in your workspace. You can copy it from the response to the request that created the session, from `ant beta:sessions list`, or from the Console.

```bash CLI
ant beta:sessions connect sesn_011CZkZAtmR3yMPDzynEDxu7
```

Without `--web`, the command needs an interactive terminal. In scripts, use `ant beta:sessions:events stream` and `ant beta:sessions:events send` instead. See [CLI scripting and automation](https://platform.claude.com/docs/en/cli-sdks-libraries/cli/scripting).
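
A wrapper that might run either by hand or from a script can check for a terminal first and fail with a clear message. This is a minimal sketch: `connect_session` is a hypothetical name, and it assumes that “interactive” means both standard input and standard output are attached to a terminal, which may differ from the check the CLI itself performs.

```bash
# Hypothetical wrapper around `ant beta:sessions connect`.
# Assumption: an interactive terminal means stdin (0) and stdout (1) are both TTYs.
connect_session() {
  if [ -t 0 ] && [ -t 1 ]; then
    ant beta:sessions connect "$1"
  else
    # Piped or redirected: point the caller at the scriptable commands and fail.
    echo "No interactive terminal: use 'ant beta:sessions:events stream' or 'ant beta:sessions:events send'." >&2
    return 1
  fi
}
```

For example, `connect_session sesn_011CZkZAtmR3yMPDzynEDxu7` attaches from a terminal, while the same call with its output piped to another command prints the message and returns a nonzero status.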

Press Ctrl+C to detach. The session keeps running, and connecting again loads its full history.

## Follow and steer the session

The terminal view shows the conversation live: messages and tool calls, with each call’s duration and outcome. A status bar shows whether the session is running, idle, or waiting for your approval. In [multiagent](https://platform.claude.com/docs/en/managed-agents/multiagent-orchestration) sessions, the view follows only the session’s primary thread, which includes the messages exchanged between the session’s own agent and the agents it delegates to.

| Key | Action |
| ----- | ----- |
| Enter | Send your input as a `user.message` event. Alt+Enter or Ctrl+J starts a new line. |
| Esc | Interrupt the agent while it’s running (`user.interrupt`). |
| Ctrl+O | Show or hide detail: tool inputs and results, token usage, and status events. `--verbose` (`-v`) starts with detail shown. |
| Page Up, Page Down | Scroll through the transcript. Scrolling up pauses following; End resumes it. |
| Ctrl+C | Detach. Ctrl+D on an empty input line also detaches. |

When a tool call is waiting for your approval, the input line changes to **Allow tool call?** This happens under an `always_ask` permission policy, or under `auto` when the server doesn’t reach a decision on the call. Select **Yes**, **No**, or **No, and tell the agent why**. The CLI sends your choice as a [`user.tool_confirmation`](https://platform.claude.com/docs/en/managed-agents/permission-policies#respond-to-confirmation-requests) event, with any reason you type as its `deny_message`.
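
The following sketch illustrates how the three choices could map onto that event. The `tool_confirmation` helper and the tool call ID are hypothetical. Only the event name and `deny_message` come from this page; the `type`, `tool_use_id`, and `result` fields and the `allow` and `deny` values are assumptions, so check them against the linked permission policies page before relying on them.

```bash
# Hypothetical helper: prints a confirmation event as JSON.
# Assumed fields: type, tool_use_id, result ("allow" or "deny").
# Usage: tool_confirmation <tool_use_id> yes|no [reason]
tool_confirmation() {
  id=$1
  choice=$2
  reason=${3:-}
  if [ "$choice" = "yes" ]; then
    # "Yes"
    printf '{"type":"user.tool_confirmation","tool_use_id":"%s","result":"allow"}\n' "$id"
  elif [ -z "$reason" ]; then
    # "No"
    printf '{"type":"user.tool_confirmation","tool_use_id":"%s","result":"deny"}\n' "$id"
  else
    # "No, and tell the agent why": escape backslashes and double quotes.
    # Assumes a single-line reason; control characters are not escaped.
    escaped=$(printf '%s' "$reason" | sed 's/\\/\\\\/g; s/"/\\"/g')
    printf '{"type":"user.tool_confirmation","tool_use_id":"%s","result":"deny","deny_message":"%s"}\n' "$id" "$escaped"
  fi
}

# example_tool_call_id is a placeholder, not a real ID.
tool_confirmation example_tool_call_id no "Run this against staging first"
```

The CLI builds and sends the event for you in the terminal view; the sketch only shows that `deny_message` is present when you give a reason.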

If the session is `terminated` or deleted, the view is read-only.

## Open the session viewer in your browser

```bash CLI
ant beta:sessions connect sesn_011CZkZAtmR3yMPDzynEDxu7 --web
```

`--web` serves the Console’s session viewer from a local server on `127.0.0.1`, prints its URL, and opens it in your browser. Add `--no-browser` to print the URL without opening the browser. As in the terminal view, you can send messages, interrupt the agent, and allow or deny tool calls. Unlike the terminal view, the browser viewer follows every thread of a multiagent session.

The URL can be opened only once, and only within 2 minutes of being printed. Reloading the tab you opened it in works, but to open the viewer anywhere else, run the command again to get a new URL. Your credentials never leave the CLI: the page sends requests only to the local `ant` process, which makes the API requests. The server runs until you press Ctrl+C.

If the viewer doesn’t open or a browser tab displays an error, follow these steps in order on the machine that runs the CLI:

1. Paste the URL from your terminal into a browser’s address bar within 2 minutes of the CLI printing it. If that machine has no browser, skip to step 3: the local server doesn’t accept connections from other machines.
2. If the viewer still doesn’t open or those 2 minutes have passed, press Ctrl+C, run the command again with `--no-browser`, and paste the new URL.
3. If the new URL fails too, press Ctrl+C, run the command without `--web`, and use the terminal view.
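
These steps differ only in the flags passed to the same command, so they can be sketched as a small helper. The `connect_via` function and its mode names are hypothetical; the flags are the ones described on this page.

```bash
# Hypothetical helper: connect_via web|paste|terminal <session_id>
# The mode names are illustrative, not part of the CLI.
connect_via() {
  case $1 in
    # First attempt: serve the viewer and open the browser.
    web) ant beta:sessions connect "$2" --web ;;
    # Step 2: print a new URL without opening the browser, then paste it.
    paste) ant beta:sessions connect "$2" --web --no-browser ;;
    # Step 3: fall back to the terminal view.
    terminal) ant beta:sessions connect "$2" ;;
    *)
      echo "usage: connect_via web|paste|terminal <session_id>" >&2
      return 2
      ;;
  esac
}
```

Press Ctrl+C before moving to the next mode. For example, on a machine with no browser, go straight to `connect_via terminal sesn_011CZkZAtmR3yMPDzynEDxu7`.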

The [latest version of `ant`](https://platform.claude.com/docs/en/cli-sdks-libraries/cli/quickstart#installation) opens the viewer through a file in your system’s temporary directory, and the file redirects the browser to the URL. A browser that can’t access that directory displays an error such as “File not found” or `ERR_FILE_NOT_FOUND` instead of the viewer. That failed attempt doesn’t count as opening the URL, so step 1 still works.