---
title: Manage resources as code with ant apply
url: https://platform.claude.com/docs/en/cli-sdks-libraries/cli/apply
description: Declare agents, environments, skills, memory stores, deployments, and vaults as files in your repository and keep the API's resources in sync with them using ant apply.
---

`ant apply` creates and updates Claude API resources from files: agents, environments, skills, memory stores, deployments, and vaults. The files live in your repository and change through the same review as your code. You describe each resource in a file, run `ant apply`, and approve the plan it shows. Then you commit the `claude-lock.json` it writes, so the next run updates the same resources instead of creating new ones.

To install and authenticate the CLI, see the [CLI quickstart](https://platform.claude.com/docs/en/cli-sdks-libraries/cli/quickstart). `ant apply` requires CLI version 1.30.0 or later.

## Apply your first agent

Write the agent as a Markdown file under `agents/` and apply it:

<CodeGroup>
  <CodeGroupItem>
    ```bash CLI
    ant apply agents/summarizer.md
    ```

    <File filename="agents/summarizer.md">
      ```markdown
      ---
      name: Summarizer
      model: claude-opus-5-6
      ---

      You are a helpful assistant that writes concise summaries.
      ```
    </File>
  </CodeGroupItem>
</CodeGroup>

The frontmatter holds the agent’s configuration (the fields from [Define your agent](https://platform.claude.com/docs/en/managed-agents/agent-setup)) and the body is its system prompt. `ant apply` [infers](https://platform.claude.com/docs/en/cli-sdks-libraries/cli/apply#kind-inference) that the file is an agent from its path, here the `agents/` directory.

In an interactive terminal, `ant apply` prints the plan and waits for your approval:

```text Output wrap
First apply  ./claude-lock.json does not exist yet and will be created

Resources will be created with
  credentials   API key (ANTHROPIC_API_KEY)
  host          api.anthropic.com
  organization  1b0c2a4d-6c1f-4f0e-9a57-2e8d1c3b4a5f
  workspace     wrkspc_01JwQvzr7rXLA5AGx3HKfFUJ

Preview  ./claude-lock.json (new)

± Name                    Plan
+ ./agents/summarizer.md  create

Resources  + 1 to create

Apply these changes? (y)es / (n)o / (d)etails y

Apply  ./claude-lock.json

± Name                    Status
+ ./agents/summarizer.md  created    agent_011CYm1BLqPXpQRk5khsSXrs

Resources  + 1 created

State written to ./claude-lock.json
```

Answer `d` to see details first: the fields of each new resource, or a field-by-field diff of each update. `--dry-run` prints that detailed plan and exits without changing anything.

To change the agent, edit the file and run `ant apply` again. The plan then shows an update instead of a create.
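The edit, preview, and apply cycle can be sketched as a small shell function. The function name `revise_summarizer` and the added prompt sentence are hypothetical; the file path and flags come from this page.

```bash
# Hypothetical helper: change the system prompt, preview the update, then apply it.
revise_summarizer() {
  # The Markdown body is the system prompt, so appending prose changes it.
  # The sentence itself is only an example.
  printf '\nKeep each summary under five sentences.\n' >> agents/summarizer.md

  # Print the detailed plan without changing anything, then apply with the usual prompt.
  ant apply --dry-run agents/summarizer.md &&
    ant apply agents/summarizer.md
}
```

Run it from the repository root, where `claude-lock.json` lives, so the plan is an update rather than a second create.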

## Commit claude-lock.json

The first `ant apply` writes the lockfile, `claude-lock.json`, in the directory you run it from, so run it from the repository root. The lockfile records the ID of the resource each file created, along with the organization and workspace the resources live in:

```json claude-lock.json
{
  "version": 1,
  "origin": {
    "base_url": "https://api.anthropic.com",
    "organization_id": "1b0c2a4d-6c1f-4f0e-9a57-2e8d1c3b4a5f",
    "workspace_id": "wrkspc_01JwQvzr7rXLA5AGx3HKfFUJ"
  },
  "resources": {
    "./agents/summarizer.md": {
      "kind": "agent",
      "id": "agent_011CYm1BLqPXpQRk5khsSXrs",
      "version": "1",
      "hash": "d23251c8d99b3613a64f3f8d87f5fad4",
      "stamp": "1"
    }
  }
}
```

Commit the lockfile with your resource files. The next run, on your machine or in CI, uses it to find these resources instead of creating them again. It’s also where you read an agent’s ID to [start a session](https://platform.claude.com/docs/en/managed-agents/sessions).
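A minimal sketch of reading an ID out of the lockfile, assuming `jq` is installed and the file has the layout shown above. The function name `lock_id` is hypothetical.

```bash
# Hypothetical helper: print the resource ID recorded for a file path.
# The path must match the lockfile key exactly, including the leading "./".
lock_id() {
  # -e makes jq exit nonzero when the path has no entry; -r prints the bare string.
  jq -er --arg path "$1" '.resources[$path].id // empty' claude-lock.json
}
```

With the lockfile above, `lock_id ./agents/summarizer.md` prints `agent_011CYm1BLqPXpQRk5khsSXrs`. Reading the ID this way keeps it out of your scripts, so they keep working if the resource is ever replaced.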

The `hash` field fingerprints what `ant apply` last sent, so a later run can detect an edited file. To detect an edit made outside these files, the command compares an agent’s or skill’s recorded `version` with the current one. For any other resource, it compares the `updated_at` timestamp recorded in `stamp` with the current one.
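The choice of comparison can be modeled as follows. This is a sketch of the rule as described here, not the CLI’s code: the function name `edited_outside` and its arguments are hypothetical.

```bash
# Hypothetical model of the outside-edit check. Succeeds when the resource drifted.
# Arguments: kind, recorded version, current version, recorded stamp, current updated_at
edited_outside() {
  case "$1" in
    agent | skill) [ "$2" != "$3" ] ;; # versioned kinds: compare versions
    *) [ "$4" != "$5" ] ;;             # other kinds: compare stamp with updated_at
  esac
}

# An agent recorded at version 1 that is now at version 2 counts as edited.
if edited_outside agent 1 2 "" ""; then
  echo "agent changed outside these files"
fi
```

This check is separate from `hash`: the hash catches changes on your side, while the version or timestamp catches changes on the API’s side.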

## Grow it into a project

You can declare the other resource kinds as files too. Each file holds the request body you would send to that kind’s create endpoint:

* An [environment](https://platform.claude.com/docs/en/managed-agents/environments) is a YAML file in `environments/`.
* A [memory store](https://platform.claude.com/docs/en/managed-agents/memory) is a YAML file in `memory_stores/`.
* A [deployment](https://platform.claude.com/docs/en/managed-agents/scheduled-deployments) is a Markdown file in `deployments/`: the frontmatter is the request body and the prose becomes the message that starts each session.
* A [skill](https://platform.claude.com/docs/en/managed-agents/skills) is a directory with a `SKILL.md` at its root, conventionally under `skills/`, uploaded as one bundle.
* A [vault](https://platform.claude.com/docs/en/managed-agents/vaults) is a YAML file in `vaults/` whose only fields are `display_name` and, optionally, `metadata`. Vault files need CLI version 1.34.0 or later.

Any resource except a skill can be written as YAML, JSON, or Markdown. In Markdown, the frontmatter is the request body and the prose fills the kind’s text field: an agent’s `system`, an environment’s or memory store’s `description`, or a deployment’s first message. A vault has no text field, so `ant apply` refuses a vault Markdown file that has prose.
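As a sketch of those rules, these commands write a memory store as Markdown and a vault as YAML. The file names, display names, and the `team` metadata key are hypothetical.

```bash
# Work in a scratch directory so no existing files are overwritten.
cd "$(mktemp -d)"
mkdir -p memory_stores vaults

# Hypothetical memory store: the prose below the frontmatter fills `description`.
cat > memory_stores/release-notes.md <<'EOF'
---
name: Release notes
---

Decisions recorded during past releases.
EOF

# Hypothetical vault: only display_name and, optionally, metadata are allowed.
# metadata holds key-value pairs.
cat > vaults/ci.yaml <<'EOF'
display_name: CI credentials
metadata:
  team: platform
EOF
```

Markdown suits resources with a long text field, while YAML is the simpler choice for a vault because it leaves no room for stray prose.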

Resources refer to each other by path. Wherever the API expects another resource’s ID, write the relative path to that resource’s file instead. `ant apply` creates the resources in dependency order and fills in the real IDs. A path under `multiagent.subagents.predefined_agents` or `multiagent.workflows.predefined_agents` needs CLI version 1.40.0 or later.

In this project, the reviewer agent lists `../skills/pr-summary` under `skills`, the agent in `agents/lead.md` lists `./reviewer.md` under `multiagent.subagents.predefined_agents`, and the deployment names its agent, environment, and memory store by path. The project has six files:

<FileExplorer>
  <File filename="agents/reviewer.md">
    ```markdown
    ---
    name: Code reviewer
    model: claude-opus-5-6
    tools:
      - type: agent_toolset_20260401
        configs:
          - name: web_search
            enabled: false
          - name: web_fetch
            enabled: false
    skills:
      - ../skills/pr-summary
    ---

    You review pull requests for correctness, security, and readability.
    ```
  </File>

  <File filename="agents/lead.md">
    ```markdown
    ---
    name: Engineering lead
    model: claude-opus-5-6
    multiagent:
      type: multiagent_20261001
      subagents:
        type: enabled
        predefined_agents:
          - ./reviewer.md
    ---

    You coordinate engineering work. Delegate code review to the reviewer.
    ```
  </File>

  <File filename="skills/pr-summary/SKILL.md">
    ```markdown
    ---
    name: pr-summary
    description: Summarize a pull request's changes and risks in the team's review format.
    ---

    # PR summary

    List what changed, why, and anything a reviewer should look at closely, in three short sections.
    ```
  </File>

  <File filename="environments/cloud.yaml">
    ```yaml
    # yaml-language-server: $schema=https://platform.claude.com/schemas/ant/beta/environment.json
    name: review-env
    description: Cloud container with limited networking for review sessions.
    config:
      type: cloud
      networking:
        type: limited
        allow_package_managers: true
    ```
  </File>

  <File filename="memory_stores/review-notes.yaml">
    ```yaml
    # yaml-language-server: $schema=https://platform.claude.com/schemas/ant/beta/memory_store.json
    name: Review notes
    description: Recurring issues and house-style decisions the reviewer has recorded between runs.
    ```
  </File>

  <File filename="deployments/nightly.md">
    ```markdown
    ---
    name: Nightly review
    agent: ../agents/reviewer.md # the API's agent field: sent as {type: agent, id, version}
    environment_id: ../environments/cloud.yaml # sent as the environment's ID
    resources:
      - path: ../memory_stores/review-notes.yaml
        access: read_write
    schedule:
      type: cron
      expression: "0 3 * * *"
      timezone: America/Los_Angeles
    ---

    Review any open pull requests. Start with the oldest.
    ```
  </File>
</FileExplorer>

Apply the whole directory:

```bash CLI
ant apply .
```

`claude-lock.json` then has an entry for each of the project’s six resources.

`ant apply` pins agent and skill references to the version it just applied, so editing `reviewer.md` or the skill updates everything that references them in the same run. A path also works inside an object, as in the deployment’s `resources` entry, where the other keys, such as `access`, are kept.
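To see why order matters, you can write the project’s references as dependency pairs and sort them with the standard `tsort` utility. This only illustrates the ordering constraint; it isn’t how the CLI is implemented, and the name `apply_order` is hypothetical.

```bash
# Hypothetical illustration: each pair is "dependency dependent",
# taken from the path references in the six files.
apply_order() {
  printf '%s %s\n' \
    skills/pr-summary agents/reviewer.md \
    agents/reviewer.md agents/lead.md \
    agents/reviewer.md deployments/nightly.md \
    environments/cloud.yaml deployments/nightly.md \
    memory_stores/review-notes.yaml deployments/nightly.md |
    tsort # prints one order in which every dependency precedes its dependents
}

apply_order
```

Several orders are valid, but the skill always comes before the reviewer, and the reviewer before the lead agent and the deployment. Following the same pairs forward shows what a skill edit reaches: the reviewer, then the lead agent and the deployment.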

To point at a resource these files don’t manage, write its ID (`agent_...`, `skill_...`) instead. Anything else, such as `{type: anthropic, skill_id: xlsx}`, is sent to the API as written.

A skill reference can also be a GitHub URL of the form `https://github.com/<owner>/<repo>/tree/<branch>/<dir>`, for example a directory of Anthropic’s open-source [skills repository](https://github.com/anthropics/skills). `ant apply` downloads that directory and uploads it, pinned to the resolved commit until you run with `--upgrade`. For a private repository, set `GITHUB_TOKEN`.

A path can also be a glob. Under `skills`, a glob references every skill it matches and skips anything else it matches, such as a README. Under an agent’s `tools`, a path or glob names YAML or JSON files instead of resources: `ant apply` inserts each file’s contents, one tool or a list of tools, into the list at that position. Put those files in a subdirectory such as `agents/tools/`, because `ant apply` refuses to insert a file that it would also read as an agent. A path or glob that matches nothing is an error. This version of the reviewer agent uses a glob for both its tools and its skills:

```markdown agents/reviewer.md
---
name: Code reviewer
model: claude-opus-5-6
tools:
  - type: agent_toolset_20260401
    configs:
      - name: web_search
        enabled: false
      - name: web_fetch
        enabled: false
  - ./tools/*.json # the tools in these files are inserted here
skills:
  - ../skills/* # every skill under skills/
---

You review pull requests for correctness, security, and readability.
```

```json agents/tools/get_ci_status.json
{
  "type": "custom",
  "name": "get_ci_status",
  "description": "Get the CI status of a pull request",
  "input_schema": {
    "type": "object",
    "properties": {
      "pull_request": {
        "type": "integer",
        "description": "Pull request number"
      }
    },
    "required": ["pull_request"]
  }
}
```
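To check what a `skills` glob would pick up before applying, you can approximate the rule in the shell. This sketch uses shell globbing and handles only paths that contain no spaces; the name `skills_matching` is hypothetical.

```bash
# Hypothetical approximation: list the skills a glob references.
# Arguments: the agent file, then the quoted glob. Runs in a subshell to contain the cd.
skills_matching() (
  cd "$(dirname "$1")" || exit 1 # references are relative to the referring file
  found=0
  for match in $2; do # unquoted on purpose, so the shell expands the glob
    [ -e "$match" ] || continue # an unmatched glob stays literal
    found=1
    # Keep directories with a SKILL.md at their root; skip anything else.
    if [ -f "$match/SKILL.md" ]; then echo "$match"; fi
  done
  [ "$found" -eq 1 ] || { echo "nothing matches $2" >&2; exit 1; }
)
```

In this project, `skills_matching agents/reviewer.md '../skills/*'` prints `../skills/pr-summary` and would leave out a `skills/README.md`.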

### How ant apply infers a file’s kind

When `ant apply` walks a directory, it determines each file’s kind from the first of these that matches:

1. A top-level `type` field in the file, such as `type: vault`.
2. The directory the file is directly in: `agents/`, `environments/`, `memory_stores/`, `deployments/`, or `vaults/`.
3. A file name that starts with the kind, such as `environment_staging.md`.
   * Vaults are the exception: `ant apply` does not take the kind from a name such as `vault_staging.yaml`, because other tools name their secrets files `vault.yml`. Keep a vault file in `vaults/` or give it `type: vault`.

It skips files that match none of these, such as READMEs and CI configuration, unless you name them on the command line. A named Markdown file that matches none is treated as an agent, and a named YAML or JSON file that matches none is an error.
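The three rules for a directory walk can be sketched as below. It’s a model of the order described here, not the CLI’s code: it reads only YAML and Markdown frontmatter. The name `infer_kind` is hypothetical.

```bash
# Hypothetical model of kind inference during a directory walk.
infer_kind() {
  # 1. An unindented `type:` line.
  declared=$(sed -n 's/^type:[[:space:]]*//p' "$1" | head -n 1)
  if [ -n "$declared" ]; then echo "$declared"; return; fi

  # 2. The directory the file is directly in.
  case "$(basename "$(dirname "$1")")" in
    agents) echo agent; return ;;
    environments) echo environment; return ;;
    memory_stores) echo memory_store; return ;;
    deployments) echo deployment; return ;;
    vaults) echo vault; return ;;
  esac

  # 3. A file name that starts with the kind. Vaults are deliberately absent.
  case "$(basename "$1")" in
    agent*) echo agent ;;
    environment*) echo environment ;;
    memory_store*) echo memory_store ;;
    deployment*) echo deployment ;;
    *) echo skip ;;
  esac
}
```

Because rule 2 looks only at the immediate directory, a file in `agents/tools/` doesn’t get the agent kind from its directory.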

## Edit and reapply

Running `ant apply` with no arguments reconciles every file the lockfile tracks. At a terminal, it also lists untracked resource files under the lockfile’s directory and offers to add them. Deleting a field from a file clears it on the resource if the API allows that field to be cleared. A field you never set, or one the API can’t clear, keeps its current value.

If a resource was edited, archived, or deleted outside these files (in the Claude Console, for example), the plan ends with `This plan cannot be applied:` and the reason. The command then exits with `refusing to apply`. Pass `--force` to overwrite the edit or create a replacement.

[Pausing or unpausing a deployment](https://platform.claude.com/docs/en/managed-agents/scheduled-deployments#managing-deployment-lifecycle) counts as an edit outside these files. This includes an [automatic pause after a failed run](https://platform.claude.com/docs/en/managed-agents/scheduled-deployments#failure-behavior). Before you pass `--force` to clear the refusal, check that nobody made other changes, because the flag overwrites those too. `--force` doesn’t unpause the deployment.

`ant apply` can also refuse a deployment that nobody edited, because some older versions read the `async_tools` field in the deployment response as an edit. To avoid this, update to CLI version 2.18.0 or later. From that version on, the command refuses a deployment that was paused or unpaused since its last apply, even if the server paused it after a failed run. Each time it refuses, check that nobody made other changes to your resources, and then pass `--force` for that apply only.
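One way to keep `--force` deliberate is to review the full plan first and force a single named file. This sketch assumes `--dry-run` and `--verbose` can be combined and that naming one file narrows what the apply touches; confirm the scope in the printed plan. The name `force_after_review` is hypothetical.

```bash
# Hypothetical helper: show the plan, ask, and only then overwrite outside edits.
force_after_review() {
  # Assumption: these two flags combine to show full field values without applying.
  ant apply --dry-run --verbose "$1"

  printf 'Overwrite changes made outside these files? [y/N] ' >&2
  read -r answer
  if [ "$answer" = y ]; then
    ant apply --force "$1"
  fi
}
```

For example, run `force_after_review deployments/nightly.md` after an automatic pause. Keeping `--force` out of scripts that run unattended means later outside edits are still refused.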

Deleting a file leaves its resource in place with a warning. `--prune` removes the resource: it deletes a skill and archives any other kind. Renaming a file therefore declares a new resource and leaves the old one in place until you prune.
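Before pruning, it can help to list lockfile entries whose file no longer exists. This sketch assumes the lockfile is formatted as shown earlier, with one `"./path": {` key per line, and that you run it from the lockfile’s directory. The name `orphaned_entries` is hypothetical.

```bash
# Hypothetical helper: print tracked paths that are gone after a delete or rename.
orphaned_entries() {
  # Assumption: each resource key sits on its own line and starts with "./".
  sed -n 's|^ *"\(\./[^"]*\)": {$|\1|p' claude-lock.json |
    while IFS= read -r path; do
      [ -e "$path" ] || echo "$path"
    done
}
```

After renaming `agents/reviewer.md`, for example, the old path shows up in this list until an apply with `--prune` removes its resource.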

`ant apply` can’t adopt a resource you created in the Console or with `ant beta:agents create`. Only what’s in the lockfile is managed, and applying a file that describes an existing agent creates a second one. If you downloaded your agent from the Console with **Export as code**, the download includes its own `claude-lock.json`, so applying it updates the resources you built there.

## Run ant apply in CI

Without a terminal, `ant apply` prints the plan and stops with `cannot ask for confirmation without a terminal; re-run with --yes to apply, or --dry-run to see the plan only`. Set up CI as follows:

* Run `ant apply --yes .` on your default branch after merge, naming the project directory. A bare `ant apply --yes` reconciles only files the lockfile already tracks and skips a newly added one.
* On pull requests, run `ant apply --dry-run .` to print the plan for reviewers. It’s informational only and exits 0 even when the plan is blocked.
* Commit the updated `claude-lock.json` to your default branch at the end of the job, even when the apply step failed partway, because a partial apply still records what it created.
* Run one apply at a time. `ant apply` stops a second run only when the same user runs both on the same machine with the same lockfile.
* Authenticate with [Workload Identity Federation](https://platform.claude.com/docs/en/manage-claude/workload-identity-federation) rather than a stored API key, as an identity that reaches the organization and workspace recorded in `claude-lock.json`. `ant apply` refuses credentials that resolve to any other organization or workspace.
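Because a dry run exits 0 even when the plan is blocked, a pull request check has to read the output if you want it to fail. A minimal sketch, assuming a blocked dry run prints the same `This plan cannot be applied:` line as a regular run; the name `check_plan` is hypothetical.

```bash
# Hypothetical pull request check: print the plan and fail when it is blocked.
check_plan() {
  status=0
  plan=$(ant apply --dry-run . 2>&1) || status=$?
  printf '%s\n' "$plan" # reviewers still see the full plan in the job log

  # Assumption: a blocked dry run includes this message in its output.
  case "$plan" in
    *"This plan cannot be applied:"*) status=1 ;;
  esac
  return "$status"
}
```

Matching on message text can break if the wording changes, so recheck it when you upgrade the CLI.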

If a run’s lockfile never reaches your default branch, the next run creates the new resources again, scheduled deployments included. If the first run also updated a resource, the next run refuses to apply instead. On GitHub, the lockfile commit is lost this way when your rules block direct pushes to that branch. To let the workflow push, [add a GitHub App to your ruleset’s bypass list](https://docs.github.com/en/repositories/configuring-branches-and-merges-in-your-repository/managing-rulesets/creating-rulesets-for-a-repository#granting-bypass-permissions-for-your-branch-or-tag-ruleset) and set `token` in the workflow’s `actions/checkout` step to the app’s [installation token](https://docs.github.com/en/apps/creating-github-apps/authenticating-with-a-github-app/making-authenticated-api-requests-with-a-github-app-in-a-github-actions-workflow).

This GitHub Actions workflow does everything on the list except the pull request plan. It applies on every push to `main`:

```yaml .github/workflows/ant-apply.yml
name: ant apply
on:
  push:
    branches: [main]
    paths-ignore: [claude-lock.json] # so the lockfile commit doesn't start this workflow again

jobs:
  apply:
    runs-on: ubuntu-latest
    environment: agents-prod # protect it in GitHub: required reviewers, main only
    concurrency: ant-apply # one apply at a time
    permissions:
      id-token: write # to request the identity token
      contents: write # to push the lockfile commit
    env:
      ANTHROPIC_FEDERATION_RULE_ID: fdrl_...
      ANTHROPIC_ORGANIZATION_ID: 00000000-0000-0000-0000-000000000000
      ANTHROPIC_SERVICE_ACCOUNT_ID: svac_...
      ANTHROPIC_IDENTITY_TOKEN_FILE: /tmp/gha-jwt
    steps:
      - uses: actions/checkout@v5
        with:
          ref: main # the tip of main, so a queued run has the previous run's lockfile commit
      - name: Install the ant CLI
        run: |
          VERSION=2.24.0
          curl -fsSL "https://github.com/anthropics/anthropic-cli/releases/download/v${VERSION}/ant_${VERSION}_linux_amd64.tar.gz" \
            | sudo tar -xz -C /usr/local/bin ant
      - name: Fetch GitHub OIDC token
        run: |
          set -o pipefail # fail the step if curl fails, instead of writing an empty token file
          curl -fsS -H "Authorization: Bearer $ACTIONS_ID_TOKEN_REQUEST_TOKEN" \
            "$ACTIONS_ID_TOKEN_REQUEST_URL&audience=https://api.anthropic.com" \
            | jq -r .value > "$ANTHROPIC_IDENTITY_TOKEN_FILE"
      - name: Apply
        run: ant apply --yes .
      - name: Commit the lockfile
        if: always() # a partial apply still records what it created
        run: |
          git diff --quiet claude-lock.json && exit 0 # nothing changed
          git config user.name "github-actions[bot]"
          git config user.email "github-actions[bot]@users.noreply.github.com"
          git commit -am "Update claude-lock.json [skip ci]"
          git pull --rebase # main can move during the apply, and a plain push would then be rejected
          git push
```

Run the first `ant apply` on your machine and commit `claude-lock.json` before you turn the workflow on. The last step commits changes only to a lockfile that Git already tracks.

To create the federation rule and service account that the `env` block names, see [Use WIF with GitHub Actions](https://platform.claude.com/docs/en/manage-claude/wif-providers/github-actions). Enable the rule for a single workspace, the one recorded in `claude-lock.json`, so that the token exchange doesn’t need a workspace ID. Because the job names an environment, its identity token’s `sub` claim is `repo:<owner>/<repo>:environment:agents-prod`, so that’s the value the rule’s `subject_prefix` must match.
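If the token exchange is rejected, comparing the token’s `sub` claim with the rule is a quick check. This sketch decodes the claim without verifying the signature, and assumes the payload is single-line JSON and that `base64 -d` is available. The name `token_sub` is hypothetical.

```bash
# Hypothetical debugging helper: print only the `sub` claim of a JWT stored in a file.
token_sub() {
  # The payload is the second dot-separated part, encoded as base64url.
  payload=$(cut -d. -f2 "$1" | tr '_-' '/+')

  # base64url drops the "=" padding that base64 -d expects, so restore it.
  case $((${#payload} % 4)) in
    2) payload="${payload}==" ;;
    3) payload="${payload}=" ;;
  esac

  # Assumption: the decoded JSON is on one line.
  printf '%s' "$payload" | base64 -d | sed -n 's/.*"sub": *"\([^"]*\)".*/\1/p'
}
```

Call it as `token_sub "$ANTHROPIC_IDENTITY_TOKEN_FILE"` after the token step. It prints the claim alone, so the token itself stays out of the job log.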

## Flags

| Flag | Effect |
| ----- | ----- |
| `--dry-run` | Print the plan and exit without applying or writing the lockfile. Exits 0 even when the plan is blocked. |
| `--yes` | Apply without asking for confirmation. Required when there’s no terminal. |
| `--force` | Apply even where a resource was changed, archived, or deleted outside these files. |
| `--prune` | Remove resources that are in the lockfile but no longer declared in a file. |
| `--upgrade` | Re-resolve skills referenced by GitHub URL, which otherwise stay pinned to the commit recorded in the lockfile. |
| `--lock-file <path>` | Use this lockfile instead of searching upward from the current directory. Keep one for each organization or workspace: `ant apply` refuses a lockfile whose organization or workspace doesn’t match your credentials. |
| `--verbose`, `-v` | Show unchanged resources and full field values in the plan. |
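To apply the same files to more than one workspace, one approach is a lockfile per workspace in the repository root. The naming scheme `claude-lock.<name>.json` and the function name `apply_to` are hypothetical, and switching credentials between runs is up to you.

```bash
# Hypothetical helper: apply the project using the lockfile for one workspace.
# The first argument picks the lockfile; the rest are passed through as flags.
apply_to() {
  target=$1
  shift
  # The current credentials must resolve to the workspace this lockfile records.
  ant apply --lock-file "claude-lock.${target}.json" "$@" .
}
```

For example, `apply_to staging --dry-run` previews the plan against `claude-lock.staging.json`. Commit each lockfile, as you would `claude-lock.json`.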

## Next steps

<CardGroup cols={3}>
  <Card title="Start a session" icon="terminal" href="https://platform.claude.com/docs/en/managed-agents/sessions">
    Run the agents you applied, from the CLI or an SDK
  </Card>

  <Card title="Scheduled deployments" icon="clock" href="https://platform.claude.com/docs/en/managed-agents/scheduled-deployments">
    Deployment fields, run history, and pausing
  </Card>

  <Card title="CLI scripting and automation" icon="code" href="https://platform.claude.com/docs/en/cli-sdks-libraries/cli/scripting">
    Scripting patterns and use from Claude Code
  </Card>
</CardGroup>