---
title: Using the CLI
url: https://platform.claude.com/docs/en/cli-sdks-libraries/cli/using
description: Command structure, output formats, GJSON transforms, request bodies, and debugging for the ant CLI.
---

This page covers the input and output mechanics of the `ant` CLI that apply to every endpoint. To install and authenticate, see the [CLI quickstart](https://platform.claude.com/docs/en/cli-sdks-libraries/cli/quickstart). To chain commands and version-control resources, see [CLI scripting and automation](https://platform.claude.com/docs/en/cli-sdks-libraries/cli/scripting).

## Command structure

Commands follow a `resource action` pattern. Nested resources use colons:

```text wrap
ant <resource>[:<subresource>] <action> [flags]
```

Run `ant --help` for the full resource list, or append `--help` to any subcommand for its flags.

Resources in beta (including agents, sessions, deployments, and environments) live under the `beta:` prefix. Commands in this namespace automatically send the appropriate `anthropic-beta` header for that resource, so you don’t need to pass it yourself. Use `--beta <header>` only to override the default (for example, to opt into a different schema version).

```bash
ant models list
ant messages create --model claude-opus-5-6 --max-tokens 1024 ...
ant beta:agents retrieve --agent-id agent_01...
ant beta:sessions:events list --session-id session_01...
```

### Global flags

| Flag | Description |
| ----- | ----- |
| `--profile` | Named profile to use for this command. With the [latest version of `ant`](https://platform.claude.com/docs/en/cli-sdks-libraries/cli/quickstart#installation), it takes precedence over `ANTHROPIC_API_KEY` and `ANTHROPIC_AUTH_TOKEN`. See [Switch between workspaces](https://platform.claude.com/docs/en/cli-sdks-libraries/cli/authentication#switch-between-workspaces) in CLI authentication options. |
| `--api-key-stdin` | Read the API key from standard input. The flag reads all of standard input, so pass the request body with [flags](https://platform.claude.com/docs/en/cli-sdks-libraries/cli/using#flags). |
| `--auth-token-stdin` | Read the bearer token from standard input. The flag reads all of standard input, so pass the request body with [flags](https://platform.claude.com/docs/en/cli-sdks-libraries/cli/using#flags). |
| `--format` | Output format: `auto`, `json`, `jsonl`, `yaml`, `pretty`, `raw`, `explore` |
| `--transform` | Filter or reshape the response with a GJSON path. See [Transform output with GJSON](https://platform.claude.com/docs/en/cli-sdks-libraries/cli/using#transform-output-with-gjson). |
| `-r`, `--raw-output` | Print string results without surrounding quotes, like `jq -r` |
| `--base-url` | Override the API base URL |
| `--workspace-id` | Workspace ID (`wrkspc_...`) to send as the `anthropic-workspace-id` header, for [API keys scoped to the organization](https://platform.claude.com/docs/en/manage-claude/api-keys#select-a-workspace). Same as setting `ANTHROPIC_WORKSPACE_ID`. [Admin API](https://platform.claude.com/docs/en/manage-claude/admin-api) commands take their own `--workspace-id`, which names the workspace they manage. |
| `--debug` | Print the full HTTP request and response to stderr |
| `--color`, `--no-color` | Turn colored output on or off. By default, standard output is colored only when it goes to a terminal. Either flag overrides the `NO_COLOR` environment variable, but not `FORCE_COLOR`. |
| `--format-error`, `--transform-error` | Same as `--format` and `--transform` but applied to [error responses](https://platform.claude.com/docs/en/cli-sdks-libraries/cli/scripting#inspect-errors) |
| `--google-cloud-*` | Settings for [Claude Models on Google Cloud (Anthropic managed)](https://platform.claude.com/docs/en/build-with-claude/claude-models-on-google-cloud/anthropic-managed). Use them instead of `--workspace-id` and `--base-url`. The flags are `--google-cloud-project`, `--google-cloud-workspace-id`, `--google-cloud-location`, and `--google-cloud-base-url`. For defaults and environment variables, see that page’s [Project, location, and workspace resolution](https://platform.claude.com/docs/en/build-with-claude/claude-models-on-google-cloud/anthropic-managed#project-location-and-workspace-resolution) section. |
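
Because `--api-key-stdin` consumes all of standard input, the request body has to come from flags. The following is a minimal sketch of that combination. The function name `say_hello_with_key_file` is hypothetical, and the sketch assumes the file you pass contains only the API key.

```bash
# Hypothetical helper. $1 is the path to a file that holds only the API key (assumption).
say_hello_with_key_file() {
  # Standard input carries the key, so every body field is a flag.
  ant --api-key-stdin messages create \
    --model claude-opus-5-6 \
    --max-tokens 1024 \
    --message '{role: user, content: "Hello"}' < "$1"
}
```

For example, `say_hello_with_key_file ./key.txt` (a hypothetical path) keeps the key itself off the command line.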

## Output formats

`auto` and `json` print indented JSON. `pretty` draws a box around the response for people to read, and its output isn’t JSON.

Commands that create or modify resources default to `auto`. List and retrieve commands default to the [interactive explorer](https://platform.claude.com/docs/en/cli-sdks-libraries/cli/using#interactive-explorer) when writing to a terminal, and to indented JSON when piped. Override either default with `--format`:

```bash
ant models retrieve --model-id claude-opus-5-6 --format yaml
```

```yaml Output
type: model
id: claude-opus-5-6
...
```

List endpoints auto-paginate. To parse list output in a script, use `--format jsonl`. Each item is one line of JSON, so `head` and `grep` return whole items. With `--format yaml`, a list’s items or a stream’s events form one YAML list that a YAML parser can read. With `--format yaml --raw-output`, strings that `--transform` selects print as plain lines instead.
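
As a minimal sketch of line-based filtering, the hypothetical function `find_agents` below keeps the first few agents whose JSON line contains a given string. It matches against the whole line, not a specific field.

```bash
# Hypothetical helper. $1 is the text to match, and $2 is the maximum number of items.
find_agents() {
  # jsonl prints one item per line, so each line that survives is a complete JSON object.
  ant beta:agents list --format jsonl | grep -F -- "$1" | head -n "$2"
}
```

For example, `find_agents "Assistant" 5` prints up to five matching agents.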

### Interactive explorer

The explorer is a fold-and-search terminal user interface (TUI) for browsing large responses. Arrow keys expand and collapse nodes, `/` searches, and `q` exits. List and retrieve commands open it by default when writing to a terminal. Pass `--format explore` to open it explicitly:

```bash
ant models list --format explore
```

## Transform output with GJSON

Use `--transform` to reshape a response before it prints. The expression is a [GJSON path](https://github.com/tidwall/gjson/blob/master/SYNTAX.md). For list endpoints, the transform runs against each item individually, not against the pagination envelope:

```bash
ant beta:agents list --transform "{id,name,model}" --format jsonl
```

```jsonl Output
{"id": "agent_011CYm1BLqPX...", "name": "Docs CLI Test Agent", "model": "claude-opus-5-6"}
{"id": "agent_011CYkVwfaEt...", "name": "Coffee Making Assistant", "model": "claude-opus-5-6"}
{"id": "agent_011CYixHhtUP...", "name": "Coding Assistant", "model": "claude-opus-5-6"}
```

What happens when the expression matches nothing depends on what it runs against:

* **A response body:** The command fails. It prints an error and the body to stderr, prints nothing to stdout, and exits with code 1. The CLI has already sent the request, so a command that creates or changes a resource still does so. This case applies to commands that return one resource and to list commands run with `--format raw`.
* **Each item of a list or a stream:** The item prints in full, and the command doesn’t fail.
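
A failed create command with `--transform` therefore doesn’t prove that nothing was created. One way a script might handle this is sketched below. The function name `create_agent_id` and the warning text are hypothetical.

```bash
# Hypothetical helper. $1 is the agent name. Prints the new agent's ID on success.
create_agent_id() {
  if ! agent_id=$(ant beta:agents create \
    --name "$1" \
    --model '{id: claude-opus-5-6}' \
    --transform id --raw-output); then
    # A transform that matches nothing fails after the request is sent, so don't retry blindly.
    echo "Command failed, but the agent might exist. Check before you retry." >&2
    return 1
  fi
  printf '%s\n' "$agent_id"
}
```

The sketch stops instead of retrying because a second call could create a duplicate resource.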

### Extract a scalar

To capture a single field as an unquoted string (for example, the ID of a newly created resource), pair `--transform` with `--raw-output`. The result is ready to assign to a shell variable:

```bash
AGENT_ID=$(ant beta:agents create \
  --name "My Agent" \
  --model '{id: claude-opus-5-6}' \
  --transform id --raw-output)
```

<Note>
  `--raw-output` is distinct from `--format raw`. `--raw-output` strips JSON quotes from string results, like `jq -r`. `--format raw` prints the response body’s raw JSON bytes without auto-paginating. On list endpoints, `--format raw` applies `--transform` to the pagination envelope rather than to each item.
</Note>
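
The two flags need different GJSON paths for the same field, as this sketch shows. Both function names are hypothetical, and the second function assumes the envelope holds its items in an array named `data`. Run the list command with `--format raw` alone to check the envelope’s actual shape.

```bash
# Hypothetical helper. The path runs against each item, across all pages.
all_model_ids() {
  ant models list --transform id --format yaml --raw-output
}

# Hypothetical helper. The path runs against one page's envelope.
# Assumption: the envelope's item array is named "data".
first_page_model_ids() {
  # In GJSON, "data.#.id" collects the id field of every element in data.
  ant models list --transform "data.#.id" --format raw
}
```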

## Passing request bodies

The right input mechanism depends on the shape of the data. Use **flags** for scalar fields and short structured values. Pass a **stdin** document for nested or multiline bodies. Use **`@file` references** to pull file contents into string or binary fields.

### Flags

Scalar fields map directly to flags. Structured fields accept a relaxed YAML-like syntax (unquoted keys, optional quotes around strings) or strict JSON:

```bash
ant beta:sessions create \
  --agent '{type: agent, id: agent_011CYm1BLqPXpQRk5khsSXrs, version: 1}' \
  --environment-id env_01595EKxaaTTGwwY3kyXdtbs \
  --title "CLI docs test session"
```

Repeatable flags build arrays. Each `--tool` or `--event` appends one element:

```bash
ant beta:agents create \
  --name "Research Agent" \
  --model '{id: claude-opus-5-6}' \
  --tool '{type: agent_toolset_20260401}' \
  --tool '{type: custom, name: search_docs, description: Search the documentation, input_schema: {type: object, properties: {query: {type: string}}}}'
```

### Stdin

To supply the full request body, pass a JSON or YAML document on stdin. The CLI sends every field of the document, including nested fields that no flag matches. It merges the document’s fields with your flags, and flags take precedence. A heredoc is convenient for multiline YAML. Quote the delimiter (as in `<<'YAML'`) to disable variable expansion inside the body.

```bash
ant beta:agents create <<'YAML'
name: Research Agent
model: claude-opus-5-6
system: |
  You are a research assistant. Cite sources for every claim.
tools:
  - type: agent_toolset_20260401
YAML
```
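
Because flags take precedence, a stdin document can act as a template whose fields you override per call. The following is a minimal sketch; the function name `create_from_template` and the field values are hypothetical.

```bash
# Hypothetical helper. $1 is the agent name.
create_from_template() {
  # --name overrides the document's name field. The other fields come from the document.
  # The quoted delimiter keeps $HOME as literal text instead of expanding it.
  ant beta:agents create --name "$1" <<'YAML'
name: Default Agent
model: claude-opus-5-6
system: |
  Refer to the home directory as $HOME in shell examples.
YAML
}
```

For example, `create_from_template "Shell Tutor"` should create an agent named `Shell Tutor` rather than `Default Agent`.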

If another command produces the document, save it to a file, then redirect the file, as in `< body.json`. Don’t pipe it: a piped document can arrive too late, and the CLI can then send the request without it and give no warning.
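
The save-then-redirect pattern can be sketched with a temporary file. The function name `create_agent_from` is hypothetical, and the sketch assumes the command you pass writes a complete JSON or YAML document to stdout.

```bash
# Hypothetical helper. The arguments are the command that generates the request body.
create_agent_from() {
  body_file=$(mktemp) || return 1
  exit_code=0
  # ant runs only after the generator finishes successfully, so the file is complete.
  "$@" > "$body_file" && ant beta:agents create < "$body_file" || exit_code=$?
  rm -f "$body_file"
  return "$exit_code"
}
```

For example, `create_agent_from ./make-body.sh` (a hypothetical script) skips the request if the script exits with an error.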

The CLI expands [file references](https://platform.claude.com/docs/en/cli-sdks-libraries/cli/using#file-references), such as `@./notes.txt`, in a stdin document: it reads the files that the document names and sends their contents in the request.

<Warning>
  A stdin document can name any file that you can read. Use one only if you trust its source as much as your own command line.
</Warning>

### File references

Flags that take a file path, such as `--file` on the upload command, accept a bare path:

```bash
ant files upload --file ./report.pdf
```

To inline a file’s contents into a string-valued field of a stdin document, prefix the path with `@` and wrap the whole value in quotes:

```bash
ant beta:agents create \
  --name "Researcher" --model '{id: claude-opus-5-6}' <<'YAML'
system: "@./prompts/researcher.txt"
YAML
```

Structured flag values work the same way. To send a PDF to the Messages API:

```bash
ant messages create \
  --model claude-opus-5-6 \
  --max-tokens 1024 \
  --message '{role: user, content: [
    {type: document, source: {type: base64, media_type: application/pdf, data: "@./scan.pdf"}},
    {type: text, text: "Extract the text from this scanned document."}
  ]}'
```

The CLI detects the file type and encodes binary files as base64 automatically. To force a specific encoding, use `@file://` for plain text or `@data://` for base64.
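
The sketch below uses both prefixes in one message. It assumes that a relative path goes directly after the prefix. The function name `summarize_scan` and the file `prompt.txt` are hypothetical.

```bash
# Hypothetical helper. Assumption: a relative path follows the prefix directly.
summarize_scan() {
  # @data:// forces base64 for the PDF, and @file:// forces plain text for the prompt.
  ant messages create \
    --model claude-opus-5-6 \
    --max-tokens 1024 \
    --message '{role: user, content: [
      {type: document, source: {type: base64, media_type: application/pdf, data: "@data://scan.pdf"}},
      {type: text, text: "@file://prompt.txt"}
    ]}'
}
```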

In a stdin document or a structured flag value, such as the value of `--message`, escape a leading `@` to send it as text. The escape depends on the quotes in the YAML or JSON itself, not on the shell’s quotes:

* **YAML or JSON with double quotes:** `"\\@username"`
* **YAML with single quotes or no quotes:** `\@username`
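
As a minimal sketch, the two hypothetical functions below show each escape in context. The shell’s single quotes and the quoted heredoc delimiter pass the backslashes through unchanged, so only the YAML quoting determines how many you write.

```bash
# Hypothetical helper. The YAML string uses double quotes, so it needs two backslashes.
send_handle_as_text() {
  ant messages create \
    --model claude-opus-5-6 \
    --max-tokens 1024 \
    --message '{role: user, content: "\\@username is my handle."}'
}

# Hypothetical helper. The YAML string uses single quotes, so it needs one backslash.
create_agent_with_handle() {
  ant beta:agents create --name "Handle Agent" --model '{id: claude-opus-5-6}' <<'YAML'
system: '\@username is the handle to greet.'
YAML
}
```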

## Custom headers

To add your own HTTP headers to the CLI’s API requests, set the `ANTHROPIC_CUSTOM_HEADERS` environment variable. For example, a proxy or gateway between the CLI and the API might require a header. Write each header as `Name: value`, with one header on each line. To use this variable, run the [latest version of `ant`](https://platform.claude.com/docs/en/cli-sdks-libraries/cli/quickstart#installation).

```bash
ANTHROPIC_CUSTOM_HEADERS="X-Team: docs
X-Environment: staging" ant models list
```

To see the headers that a command sends, run it with the [`--debug` flag](https://platform.claude.com/docs/en/cli-sdks-libraries/cli/using#debugging).

The CLI sends your API key in the [`Authorization` header](https://platform.claude.com/docs/en/api/migration-2026-10-21#sdk-authorization-bearer). If a proxy or gateway requires the key in `X-Api-Key`, add the line `X-Api-Key: <key>` to `ANTHROPIC_CUSTOM_HEADERS`. Then unset `ANTHROPIC_API_KEY` and `ANTHROPIC_AUTH_TOKEN` so that the CLI doesn’t also send `Authorization`.
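
One way to apply these steps to a single command is a function that runs in a subshell. This sketch assumes the key starts in `ANTHROPIC_API_KEY`. The function name `ant_via_gateway` and the `GATEWAY_URL` variable are hypothetical.

```bash
# Hypothetical helper. The parentheses run the body in a subshell, so the changes stay local.
ant_via_gateway() (
  # Move the key into a custom header. This replaces any headers already in the variable.
  ANTHROPIC_CUSTOM_HEADERS="X-Api-Key: $ANTHROPIC_API_KEY"
  export ANTHROPIC_CUSTOM_HEADERS
  unset ANTHROPIC_API_KEY ANTHROPIC_AUTH_TOKEN
  # GATEWAY_URL is a hypothetical variable that holds the gateway's base URL.
  ant --base-url "$GATEWAY_URL" "$@"
)
```

For example, `ant_via_gateway models list` leaves `ANTHROPIC_API_KEY` set in your terminal after it returns.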

With `--profile`, the CLI ignores `ANTHROPIC_BASE_URL` and any `Authorization` or `X-Api-Key` line in `ANTHROPIC_CUSTOM_HEADERS` unless you pipe a key or token to the command. Set the proxy or gateway URL with `--base-url` or the profile’s `base_url`. For the other rules, see [Switch between workspaces](https://platform.claude.com/docs/en/cli-sdks-libraries/cli/authentication#switch-between-workspaces) in CLI authentication options.

If you export `ANTHROPIC_CUSTOM_HEADERS`, any other program in the same terminal that reads the variable also sends those headers. This includes Claude Code and programs that use the SDK.

On [Claude Models on Google Cloud (Anthropic managed)](https://platform.claude.com/docs/en/build-with-claude/claude-models-on-google-cloud/anthropic-managed), the CLI ignores `ANTHROPIC_CUSTOM_HEADERS`, so custom headers are not available.

## Debugging

Add `--debug` to any command to print the exact HTTP request and response (headers and body) to stderr. API keys are redacted.

```bash
ant --debug beta:agents list
```

```text Output wrap
GET /v1/agents HTTP/1.1
Host: api.anthropic.com
Anthropic-Beta: managed-agents-2026-04-01
Anthropic-Version: 2026-10-21
Authorization: Bearer <REDACTED>
...
```
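
Because the debug output goes to stderr, you can save it separately from the command’s result. The following is a minimal sketch; the function name `ant_traced` is hypothetical.

```bash
# Hypothetical helper. $1 is the log file, and the remaining arguments go to ant.
ant_traced() {
  log_file=$1
  shift
  # Everything on stderr, including error messages, goes to the log. Stdout is unchanged.
  ant --debug "$@" 2> "$log_file"
}
```

For example, `ant_traced debug.log beta:agents list --format jsonl` prints the agents and writes the HTTP exchange to `debug.log` (a hypothetical file name). The log includes request and response bodies, so review it before you share it.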

## Available resources

Every API resource the CLI exposes is documented in the [API reference](https://platform.claude.com/docs/en/api/cli/messages/create). For a local list, run `ant --help`, and append `--help` to any subcommand for its flags and parameters.

## Next steps

<CardGroup cols={3}>
  <Card title="CLI scripting and automation" icon="code" href="https://platform.claude.com/docs/en/cli-sdks-libraries/cli/scripting">
    Version control for API resources, scripting patterns, and use from Claude Code
  </Card>

  <Card title="API reference" icon="book" href="https://platform.claude.com/docs/en/api/cli/messages/create">
    Endpoint-specific parameters, request fields, and response schemas
  </Card>

  <Card title="CLI authentication options" icon="lock" href="https://platform.claude.com/docs/en/cli-sdks-libraries/cli/authentication">
    API keys, headless hosts, multiple workspaces, and named profiles
  </Card>
</CardGroup>
